## Contributing to documentation

The documentation for this SDK lives at [platform.claude.com/docs/en/api/sdks/java](https://platform.claude.com/docs/en/api/sdks/java). To suggest changes, open an issue.

## Setting up the environment

This repository uses Gradle as its build tool.

To set up the repository, run:

```sh
$ ./gradlew build
```

This installs all required dependencies and builds the project.

## Modifying/Adding code

Most of the SDK is generated code. Manual changes persist across generator runs, but they may
cause merge conflicts with changes from the generator. The generator never modifies the contents
of the `anthropic-java-example/` directory.

## Adding and running examples

The generator does not modify any files in the `anthropic-java-example/` directory, so you can freely edit them or add new ones.

```sh
# Run an example
$ ./gradlew :anthropic-java-example:run
```

## Running tests

Most tests run against a mock server generated from the OpenAPI spec. `./scripts/test` starts
one for you and shuts it down when it finishes, so usually there is nothing to set up:

```sh
$ ./scripts/test
```

The spec URL is read from `.stats.yml`, so you do not need to pass a path to the spec.

To keep a mock server running across several test runs, start it yourself first; `./scripts/test`
will detect and reuse it:

```sh
$ ./scripts/mock --daemon   # background, on 127.0.0.1:4010
$ ./scripts/mock            # or in the foreground
```
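
If you are unsure whether a mock server is already up, you can probe its address. This is a minimal
sketch, assuming `curl` is installed and the server uses the `127.0.0.1:4010` address shown above;
`mock_is_up` is a hypothetical helper name, not a script in this repository.

```sh
# Hypothetical helper: succeeds if anything answers HTTP on the mock server's address.
# Without --fail, curl exits 0 for any HTTP status, so this only checks reachability.
mock_is_up() {
  curl --silent --output /dev/null --max-time 2 http://127.0.0.1:4010/
}
```

For example, `mock_is_up || ./scripts/mock --daemon` starts a server only when none is reachable.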

To run the tests against a server other than the mock, set `TEST_API_BASE_URL` to that server's base URL.
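
One way to do this is to set the variable for a single invocation so it does not leak into later
runs. This is a minimal sketch, assuming you run it from the repository root; `test_against` is a
hypothetical helper name.

```sh
# Hypothetical helper: run the suite once against the base URL given as $1.
# The assignment prefix scopes TEST_API_BASE_URL to this one command.
test_against() {
  TEST_API_BASE_URL="$1" ./scripts/test
}
```

For example, `test_against http://127.0.0.1:8080` (a placeholder address) targets a server on port 8080.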

Without a mock server, the suite does not simply fail: many tests never run at all, so a green
result is not meaningful. Check that the number of tests executed looks complete.
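
One way to get that number is to sum the JUnit XML reports. This is a minimal sketch, assuming the
modules keep Gradle's default report location (`build/test-results/`) with one `<testsuite>` tag
per line; `count_tests` is a hypothetical helper name.

```sh
# Hypothetical helper: total the tests and skipped tests reported under $1 (default: .).
# Assumes Gradle's default JUnit XML output in each module's build/test-results/.
count_tests() {
  find "${1:-.}" -path '*/build/test-results/*' -name '*.xml' -exec cat {} + |
    awk '/<testsuite / {
           # Extract the digits between the quotes of each attribute.
           if (match($0, / tests="[0-9]+"/))   tests   += substr($0, RSTART + 8,  RLENGTH - 9)
           if (match($0, / skipped="[0-9]+"/)) skipped += substr($0, RSTART + 10, RLENGTH - 11)
         }
         END { printf "tests=%d skipped=%d\n", tests, skipped }'
}
```

Reports left over from earlier runs are counted too, so compare totals from a clean build.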

The `anthropic-java-ecosystem-test` module verifies that the SDK still works for downstream
consumers: it runs ProGuard/R8 shrinking checks, executes a Java consumer on a real Java 8 runtime,
and compiles and runs a Kotlin consumer with the Kotlin 1.8.20 compiler. The Java 8 and Kotlin
checks select a JDK 8 via Gradle toolchains. On a local machine without a JDK 8, these checks are
skipped, so `./gradlew test` still works; install any JDK 8 (for example, Temurin 8) to run them.
CI always provisions a JDK 8 and fails if it is missing, so the checks can never be silently
skipped there.
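
To see whether Gradle can find a Java 8 installation, you can inspect the output of its built-in
`javaToolchains` task. This is a minimal sketch, assuming the report prints a `Language Version:`
line for each detected installation; `has_java8` is a hypothetical helper name.

```sh
# Hypothetical helper: succeeds if Gradle reports a toolchain with language version 8.
# Assumes the report contains lines such as "| Language Version:   8".
has_java8() {
  ./gradlew -q javaToolchains | grep -E 'Language Version: +8[[:space:]]*$' > /dev/null
}
```

The match does not distinguish a JDK from a JRE, so read the full report if the checks are still skipped.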

## Dependency lockfiles

Every module (and `buildSrc`) pins its resolved dependency graph to a checked-in `gradle.lockfile`.
Locking runs in strict mode, so the build fails if a configuration is resolved without matching
lock state. This happens, for example, after you add a dependency or bump a version in
`gradle/libs.versions.toml`.

To regenerate the lockfiles after changing dependencies:

```sh
$ ./scripts/lock
```

Commit the updated `gradle.lockfile` files alongside the dependency change.
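
Regenerating and staging can be combined so no module's lockfile is left out. This is a minimal
sketch, assuming the change was made in `gradle/libs.versions.toml` and you run it from the
repository root; `relock` is a hypothetical helper name.

```sh
# Hypothetical helper: regenerate the lockfiles, then stage them with the version catalog.
# The pattern is quoted so git expands it, matching lockfiles in every subdirectory.
relock() {
  ./scripts/lock && git add -- gradle/libs.versions.toml '*gradle.lockfile'
}
```

If you also edited a module's build script, stage that file separately.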

## Linting and formatting

This repository uses [ktfmt](https://github.com/facebook/ktfmt) for Kotlin formatting, [palantir-java-format](https://github.com/palantir/palantir-java-format) for Java formatting, and [detekt](https://detekt.dev) for static analysis. The detekt configuration is an allowlist at [`config/detekt/detekt.yml`](config/detekt/detekt.yml) plus custom Java-interop rules in [`anthropic-java-detekt-rules`](anthropic-java-detekt-rules); pre-existing findings are baselined per module under `config/detekt/`.

To lint:

```sh
$ ./scripts/lint
```

To format:

```sh
$ ./scripts/format
```

## Publishing and releases

Changes made through the automated release PR pipeline should be published to Maven Central automatically. Changes
made outside that pipeline may need to be released manually.

## License

By contributing to this repository, you agree that your contributions are licensed under the Apache License, Version 2.0 (see [LICENSE](LICENSE)).
