# Anthropic SDK for Java

[![Maven Central](https://img.shields.io/maven-central/v/com.anthropic/anthropic-java)](https://central.sonatype.com/artifact/com.anthropic/anthropic-java)

The Anthropic SDK for Java provides access to the [Claude API](https://docs.anthropic.com/en/api/) from Java applications.

## Documentation

Full documentation is available at **[platform.claude.com/docs/en/api/sdks/java](https://platform.claude.com/docs/en/api/sdks/java)**.

## Installation

<!-- x-release-please-start-version -->

### Gradle

```kotlin
// Add inside the `dependencies` block of build.gradle.kts
implementation("com.anthropic:anthropic-java:3.27.0")
```

### Maven

```xml
<!-- Add inside the dependencies element of pom.xml -->
<dependency>
  <groupId>com.anthropic</groupId>
  <artifactId>anthropic-java</artifactId>
  <version>3.27.0</version>
</dependency>
```

<!-- x-release-please-end -->

## Getting started

```java
import com.anthropic.client.AnthropicClient;
import com.anthropic.client.okhttp.AnthropicOkHttpClient;
import com.anthropic.models.messages.Message;
import com.anthropic.models.messages.MessageCreateParams;
import com.anthropic.models.messages.Model;

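public class Main {
    public static void main(String[] args) {
        // Configures using the `ANTHROPIC_API_KEY` environment variable
        AnthropicClient client = AnthropicOkHttpClient.fromEnv();

        // Build a request with one user message and a 1024-token cap on the reply
        MessageCreateParams params = MessageCreateParams.builder()
            .maxTokens(1024L)
            .addUserMessage("Hello, Claude")
            .model(Model.CLAUDE_OPUS_5_6)
            .build();

        // Send the request and print the content blocks of the reply
        Message message = client.messages().create(params);
        System.out.println(message.content());
    }
}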
```
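Because `fromEnv()` reads `ANTHROPIC_API_KEY` from the environment, it can help to confirm the variable is set before creating the client. Here is a minimal sketch of such a check, using only the standard library. `ApiKeyCheck` and `requireApiKey` are hypothetical names for illustration and are not part of the SDK.

```java
import java.util.Map;

// Hypothetical helper, not part of the SDK
final class ApiKeyCheck {
    static final String VARIABLE = "ANTHROPIC_API_KEY";

    // Returns the key, or throws if it is missing or blank.
    // Takes the environment as a map so it can be tested without real credentials.
    static String requireApiKey(Map<String, String> env) {
        String key = env.get(VARIABLE);
        // trim().isEmpty() rather than isBlank(), which needs Java 11
        if (key == null || key.trim().isEmpty()) {
            throw new IllegalStateException(VARIABLE + " is not set");
        }
        return key;
    }

    public static void main(String[] args) {
        try {
            requireApiKey(System.getenv());
            // Report only that the key exists; never print the key itself
            System.out.println(VARIABLE + " is set");
        } catch (IllegalStateException e) {
            System.err.println(e.getMessage());
        }
    }
}
```

Calling `ApiKeyCheck.requireApiKey(System.getenv())` at startup would surface a missing key before any request is sent. It only checks that a value is present, not that the key is valid.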

## Requirements

This library requires Java 8 or later.

## Contributing

See [CONTRIBUTING.md](./CONTRIBUTING.md).

## License

This project is licensed under the Apache License, Version 2.0. See the [LICENSE](LICENSE) file for details. Versions released before the change from the MIT License, and third-party contributions merged before it, remain under the MIT License. See [LICENSE-MIT](LICENSE-MIT).
