# Review instructions

## Report these as Important, in addition to functional bugs

- A violation of this repository's `CLAUDE.md`. Quote the rule it breaks
- A new public name, parameter or option that the PR description does not list
- A new hand-written public name, parameter or option with a word in the wrong
  case, unless it overrides or implements an existing one, or is the same option
  on another client. In PascalCase and camelCase:
  - An initialism must be written like a word (`ApiKey`, `AwsClient`, `UserId`)
  - A product name that isn't an initialism must keep its capitals (`GitLab`)
- A behavior change that still applies with the PR's feature switched off
- A client-side copy of validation that the API already does
- A new runtime check that the code could go on without, when it checks an API
  response (including a model's tool input) or the type of input that the
  caller's types already cover, even in a language that doesn't enforce those
  types. A clearer error for a value that would fail anyway doesn't justify the
  check, and neither does being more idiomatic or more robust. This rule doesn't
  cover:
  - A null check on an optional value
  - A check on a value that decides a security or permission question
  - A tool runner parsing a model's tool input into the tool's declared type
  - A check before reading into an error body that may not be an object, where
    that read would otherwise throw. The fields it reads still pass through
    as-is
- Code that validates, reorders, defaults or drops part of a request the caller
  built
- Code that fails on an enum member, union variant or field this version does
  not know
- A fix made to one copy of logic that exists more than once
- A behavior change with no test that fails before the change and passes after
  it
- A hand-written list of fields, variants or names that generated code also
  carries, where a missed member would cause a bug and no tripwire test fails
  when the two lists drift apart
- A comment that restates the code, or that runs past three lines on a symbol
  that is not public
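
A minimal sketch of the unknown-member rule. `Status`, `StatusLabels` and the
wire values are hypothetical and not from this repository. The point is only
that the first method breaks when the API adds a value and the second does not.

```java
import java.util.Locale;

// Hypothetical enum standing in for a set of values the API may extend.
enum Status { ACTIVE, ARCHIVED }

// Hypothetical helper.
final class StatusLabels {
    // Report: valueOf throws IllegalArgumentException for a value added later.
    static String strict(String wire) {
        return Status.valueOf(wire.toUpperCase(Locale.ROOT)).name();
    }

    // Fine: a value this version does not know passes through unchanged.
    static String lenient(String wire) {
        for (Status status : Status.values()) {
            if (status.name().equalsIgnoreCase(wire)) {
                return status.name();
            }
        }
        return wire;
    }
}
```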
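
One possible shape for a tripwire test, assuming the generated code exposes its
members as an enum. `EventType`, `EventRouter` and `EventRouterTripwire` are
hypothetical names.

```java
import java.util.EnumSet;
import java.util.Set;

// Hypothetical stand-in for a generated enum.
enum EventType { START, DELTA, STOP }

// Hypothetical hand-written code that repeats the generated members.
final class EventRouter {
    static final Set<EventType> HANDLED =
            EnumSet.of(EventType.START, EventType.DELTA, EventType.STOP);
}

// Hypothetical tripwire, called from a test.
final class EventRouterTripwire {
    static Set<EventType> missingFrom(Set<EventType> handled) {
        // allOf reads the generated enum, so it grows on regeneration.
        Set<EventType> missing = EnumSet.allOf(EventType.class);
        missing.removeAll(handled);
        return missing;
    }

    static void check() {
        Set<EventType> missing = missingFrom(EventRouter.HANDLED);
        if (!missing.isEmpty()) {
            throw new AssertionError("Add to EventRouter.HANDLED: " + missing);
        }
    }
}
```

The expected side comes from the generated type rather than from a second
hand-written list, so a new member fails the test instead of being skipped.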

## Don't report these

- A missing runtime check of an API response, a missing runtime type check of
  input the caller's types cover, or missing client-side validation. Don't
  suggest one as an idiom or for robustness. The exceptions are:
  - A value that decides a security or permission question
  - A read into an error body that may not be an object, where that read would
    otherwise throw. The fields it reads still pass through as-is
- What an application can do to its own process, credentials or telemetry
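
A minimal sketch of the error-body exception, assuming the body has already been
parsed into a `Map`, a scalar or `null`. `ErrorBodies` and the `"message"` key
are hypothetical.

```java
import java.util.Map;

// Hypothetical helper; the "message" key is an assumption.
final class ErrorBodies {
    static Object message(Object body) {
        // Allowed check: without it, a plain-text or null body would throw.
        if (!(body instanceof Map)) {
            return null;
        }
        // No type check on the field itself; it passes through as-is.
        return ((Map<?, ?>) body).get("message");
    }
}
```

A missing `instanceof Map` guard is reportable here. A missing check that
`message` is a string is not.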

## This repository's own rules

The generator writes every part of this file outside this section. Rules for
reviewing this repository's hand-written code go in this section, and a change
anywhere else in the file belongs in the generator.

### Report these as Important, in addition to functional bugs

- An `HttpResponse` that a client, backend or interceptor neither returns nor
  closes on a path that retries or throws
- A request or response body that code reads and then also sends or returns,
  without calling `buffered()` on it first
- A public function that derives a JSON schema from a `Class` and has no
  `JsonSchemaLocalValidation` parameter, or has one that is not the last
  parameter or does not default to `JsonSchemaLocalValidation.YES`
- A new entry in `config/detekt/baseline-*.xml` for code the diff adds
- A field read by name out of a `JsonValue` (through `_json()`, `asObject()` or
  `JsonValue.from(model)`) when a generated accessor returns it
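
A minimal sketch of the return-or-close rule. `Response` is a hypothetical
stand-in for `HttpResponse`, and `Retrier` and its retry-on-5xx policy are
assumptions for illustration.

```java
import java.util.function.Supplier;

// Hypothetical stand-in for HttpResponse.
interface Response extends AutoCloseable {
    int status();

    @Override
    void close();
}

// Hypothetical retry loop; retrying on status >= 500 is an assumption.
final class Retrier {
    static Response send(Supplier<Response> call, int maxRetries) {
        for (int attempt = 0; ; attempt++) {
            Response response = call.get();
            int status = response.status();
            if (status < 500) {
                // Returned, so the caller now owns closing it.
                return response;
            }
            // Both paths below abandon the response, so it is closed first.
            response.close();
            if (attempt == maxRetries) {
                throw new IllegalStateException("gave up with status " + status);
            }
        }
    }
}
```

Dropping the `close()` call, or moving it below the `throw`, is the kind of diff
this rule is meant to catch.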

### Don't report these

- A test that uses `@Isolated` where `CLAUDE.md`'s Tests section asks for a
  `@ResourceLock`
- A warning on `System.err` that does not check the log level
- A helper that uses the default `jsonMapper()`, not the client's `jsonMapper`
  option
